# Long-Horizon Coding Agent Demo

> [!IMPORTANT]
> **This repository is archived.** It was built for the AWS re:Invent 2025 demo and is no longer maintained. The code is provided as-is for reference. No further updates, bug fixes, or security patches will be made, and issues and pull requests will not be reviewed.
>
> If you adapt this code, treat it as a starting point — not a production-ready template. In particular, review the IAM policies, the agent's command allowlist, and the test-verification gates against your own threat model before deploying to any account that holds real workloads or data.

An autonomous agent system that builds full-stack applications from GitHub issues using AWS Bedrock AgentCore and the Claude Agent SDK.

## Quick Start

### Prerequisites

- AWS account with Bedrock AgentCore access
- GitHub repository with Actions enabled
- Docker installed locally
- AWS CLI and CDK configured
- `agentcore` CLI installed (`pip install bedrock-agentcore`). **Note**: the `agentcore launch`, `push`, and `build` subcommands are broken; use the `make` targets below instead.
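
A minimal sketch for confirming the command-line tools are installed before you start. `check_tools` is a hypothetical helper (not part of this repo). It assumes the CDK CLI is on your `PATH` as `cdk`, and it also checks `gh` and `make` because later steps use them.

```bash
# Hypothetical helper: print each command missing from PATH, return 1 if any are missing
check_tools() {
  local missing=0 tool
  for tool in "$@"; do
    if ! command -v "$tool" >/dev/null 2>&1; then
      echo "missing: $tool"
      missing=1
    fi
  done
  return "$missing"
}

if check_tools docker aws cdk agentcore gh make; then
  echo "all tools found"
fi
```

This only checks that the binaries exist, not that your AWS credentials or AgentCore access are valid.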

### Deployment Steps

```bash
# 0. Copy and fill in your local config
cp Makefile.local.example Makefile.local
# Edit Makefile.local: set AWS_PROFILE, AWS_REGION, VPC_ID, GITHUB_REPO

# 1. Deploy CDK infrastructure (ECR, S3 buckets, CloudFront, IAM roles)
make deploy-infra

# 2. Build and push the Docker image (ECR URI from: make show-config)
aws ecr get-login-password --region us-east-1 | docker login --username AWS --password-stdin <ECR_URI>
docker build --platform linux/arm64 -t <ECR_URI>:latest .
docker push <ECR_URI>:latest

# 3. Create the AgentCore runtime (first time only)
make create-runtime
# Copy the agentRuntimeId from the output into Makefile.local as AGENT_RUNTIME_ID
# Then update the runtime environment:
make update-runtime-env
```
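
Steps 0 and 3 both edit `Makefile.local` by hand. As a rough sketch, those edits can be scripted, assuming the file holds one plain `KEY = value` assignment per line (check `Makefile.local.example` for the real format). `set_make_var` is a hypothetical helper, not a repo command.

```bash
# Hypothetical helper: set KEY = value in a Makefile fragment, replacing any earlier assignment
# Assumption: one unindented assignment per line, using =, := or ?=
set_make_var() {
  local file=$1 key=$2 value=$3 tmp
  [ -f "$file" ] || { echo "not found: $file" >&2; return 1; }
  tmp=$(mktemp) || return 1
  # Keep every line except assignments to KEY (grep exits 1 when no lines remain)
  grep -Ev "^${key}[[:space:]]*[:?]?=" "$file" > "$tmp" || true
  printf '%s = %s\n' "$key" "$value" >> "$tmp"
  cat "$tmp" > "$file" && rm -f "$tmp"
}

# Usage, with the agentRuntimeId from `make create-runtime`:
#   set_make_var Makefile.local AGENT_RUNTIME_ID "<agentRuntimeId>"
```

Because the old assignment is removed first, re-running it after recreating the runtime does not leave duplicate entries.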

### GitHub Setup

1. **Secrets** (Settings > Secrets and variables > Actions > Secrets):

   | Secret | Description |
   |--------|-------------|
   | `AWS_ACCESS_KEY_ID` | IAM user access key for GitHub Actions |
   | `AWS_SECRET_ACCESS_KEY` | IAM user secret key |
   | `AWS_AGENTCORE_ROLE_ARN` | IAM role ARN for invoking AgentCore (output of CDK deploy) |
   | `AWS_PREVIEW_DEPLOY_ROLE_ARN` | IAM role ARN for deploying previews (output of CDK deploy) |
   | `AWS_INFRA_DEPLOY_ROLE_ARN` | IAM role ARN for deploying agent-written CDK infra (output of CDK deploy) |

2. **Variables** (Settings > Secrets and variables > Actions > Variables):

   | Variable | Description |
   |----------|-------------|
   | `AUTHORIZED_APPROVERS` | Comma-separated GitHub usernames who can approve builds |
   | `AWS_REGION` | AWS region where infrastructure is deployed (e.g. `us-east-1`) |
   | `AGENTCORE_AGENT_ID` | AgentCore runtime ID (from `make create-runtime` output) |
   | `APP_CDK_STACK_NAME` | CDK stack name for agent-generated app (e.g. `canopy-app-stack`) |
   | `PREVIEWS_BUCKET_NAME` | S3 bucket for preview deployments (output of CDK deploy) |
   | `PREVIEWS_CDN_DOMAIN` | CloudFront domain for previews (output of CDK deploy) |
   | `PREVIEWS_DISTRIBUTION_ID` | CloudFront distribution ID for cache invalidation (output of CDK deploy) |

3. **Labels** (create these before running the workflows; replace `OWNER/REPO` with your repository):

   ```bash
   gh api repos/OWNER/REPO/labels -f name="agent-building" -f color="FBCA04" -f description="Agent is actively working on this issue"
   gh api repos/OWNER/REPO/labels -f name="agent-complete" -f color="0E8A16" -f description="Agent has completed this issue"
   gh api repos/OWNER/REPO/labels -f name="tests-failed" -f color="D93F0B" -f description="Tests failed during agent build"
   ```
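
The secrets and variables above can also be set with the GitHub CLI instead of the Settings UI. A minimal sketch, assuming `gh` is authenticated with access to the repository's settings and each value is already stored in a shell variable of the same name. `push_github_config` is a hypothetical helper.

```bash
# Hypothetical helper: copy same-named shell variables into GitHub Actions secrets and variables
push_github_config() {
  local repo=$1 name
  local secrets=(AWS_ACCESS_KEY_ID AWS_SECRET_ACCESS_KEY AWS_AGENTCORE_ROLE_ARN
                 AWS_PREVIEW_DEPLOY_ROLE_ARN AWS_INFRA_DEPLOY_ROLE_ARN)
  local variables=(AUTHORIZED_APPROVERS AWS_REGION AGENTCORE_AGENT_ID APP_CDK_STACK_NAME
                   PREVIEWS_BUCKET_NAME PREVIEWS_CDN_DOMAIN PREVIEWS_DISTRIBUTION_ID)

  # Validate everything first so a missing value cannot leave the repo half-configured
  for name in "${secrets[@]}" "${variables[@]}"; do
    [ -n "${!name:-}" ] || { echo "unset: $name" >&2; return 1; }
  done

  # Secrets go through stdin so they do not appear in the process list
  for name in "${secrets[@]}"; do
    printf '%s' "${!name}" | gh secret set "$name" --repo "$repo" || return 1
  done

  for name in "${variables[@]}"; do
    gh variable set "$name" --repo "$repo" --body "${!name}" || return 1
  done
}

# Usage:
#   push_github_config OWNER/REPO
```

Leave `AWS_ACCESS_KEY_ID` and `AWS_SECRET_ACCESS_KEY` unexported so your local `aws` commands do not pick up the GitHub Actions user's credentials.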

### AWS Secrets Manager

The agent reads these secrets at runtime:

| Secret Name | Description |
|-------------|-------------|
| `claude-code/{env}/anthropic-api-key` | Anthropic API key (not needed if using Bedrock) |
| `claude-code/{env}/github-token` | Default GitHub PAT (fallback) |
| `claude-code/{env}/github-token-{org}` | Org-specific GitHub PAT (optional) |

`{env}` is the environment name (default: `reinvent`) and `{org}` is the GitHub organization name.
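
The table implies a lookup order: try the org-specific token first, then fall back to the default. A minimal sketch of that order with the AWS CLI, assuming each token is stored as a plain `SecretString`. `get_github_token` is a hypothetical helper, and the agent's own lookup code may differ.

```bash
# Hypothetical helper: print the org-specific PAT if it exists, else the default PAT
# Assumption: each secret holds the token as a plain SecretString
get_github_token() {
  local env_name=${1:-reinvent} org=${2:-} id
  # The org-specific name is only tried when an org was given
  for id in ${org:+"claude-code/$env_name/github-token-$org"} \
            "claude-code/$env_name/github-token"; do
    if aws secretsmanager get-secret-value --secret-id "$id" \
         --query SecretString --output text 2>/dev/null; then
      return 0
    fi
  done
  echo "no GitHub token found for env: $env_name" >&2
  return 1
}

# Usage (my-org is a placeholder):
#   token=$(get_github_token reinvent my-org)
```

Any lookup failure triggers the fallback here, including a permissions error, so remove `2>/dev/null` when debugging.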

## How It Works

1. **User creates a GitHub issue** with a feature request
2. **Users vote** with reactions to prioritize what gets built
3. **Authorized user approves** by adding a reaction
4. **Issue poller** (runs every 5 min) detects approved issues, sorted by votes
5. **Agent builder** workflow acquires lock and invokes AWS Bedrock AgentCore
6. **Bedrock entrypoint** clones the repo and starts the Claude agent
7. **Agent builds the feature** following the build plan, taking screenshots, running tests
8. **Progress is tracked** via commits pushed to the `agent-runtime` branch
9. **On completion**, the `agent-complete` label is added
10. **Deploy preview** workflow builds and deploys to CloudFront
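
Steps 3 and 4 can be sketched as a filter and a sort. The input format, the tie-break on issue number, the sample data, and the function name are assumptions for illustration. See `issue-poller.yml` for the actual logic.

```bash
# Hypothetical helper: print the approved issue with the most votes
# Assumed stdin format, one issue per line: <number> <votes> <users who added the approval reaction>
pick_next_issue() {
  awk -v approvers="$1" '
    BEGIN { n = split(approvers, a, ","); for (i = 1; i <= n; i++) ok[a[i]] = 1 }
    { m = split($3, r, ","); for (j = 1; j <= m; j++) if (r[j] in ok) { print $1, $2; break } }
  ' |
    sort -k2,2nr -k1,1n |        # most votes first; lowest issue number breaks ties
    awk 'NR == 1 { print $1 }'
}

# Made-up sample data: issue 14 has the most votes but no authorized approval
printf '%s\n' '12 5 bob' '14 9 dave' '15 5 alice' '17 8 alice,dave' |
  pick_next_issue "alice,bob"   # prints 17
```

Filtering before sorting means votes only decide the order of approved issues; they never substitute for approval.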

## Creating a New Project

> **Recommended**: Run `claude` in this repo for an interactive guided setup. Claude will check your prerequisites, help you write a `BUILD_PLAN.md`, deploy the infrastructure, and trigger the agent, all through conversation.

The agent uses `PROJECT_NAME` to find build plans and configure each project. To build something other than the default Canopy app:

### 1. Create a build plan directory

```
prompts/
  myapp/
    BUILD_PLAN.md         # Required: full project specification
    EXAMPLE_TEST.txt      # Optional: example test for the agent to follow
    DEBUGGING_GUIDE.md    # Optional: project-specific debugging tips
```

### 2. Write BUILD_PLAN.md

This is the most important file. It tells the agent exactly what to build. Include:

- **Project overview** — what the app does, who it's for
- **Technology stack** — framework, build tools, styling, backend
- **API specification** — endpoints, request/response schemas
- **Data models** — entities, relationships, database design
- **UI specification** — pages, components, layout
- **Test requirements** — what tests to write, how to run them

See `prompts/canopy/BUILD_PLAN.md` for a complete example.
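
To start from a blank outline, a minimal sketch that creates the directory and a `BUILD_PLAN.md` with one heading per item above. `new_project` is a hypothetical helper, and the heading layout is an assumption rather than a format the agent requires.

```bash
# Hypothetical helper: scaffold prompts/<name>/BUILD_PLAN.md (run from the repo root)
new_project() {
  local dir="prompts/$1" section
  if [ -e "$dir/BUILD_PLAN.md" ]; then
    echo "refusing to overwrite $dir/BUILD_PLAN.md" >&2
    return 1
  fi
  mkdir -p "$dir" || return 1
  {
    echo "# $1 Build Plan"
    # Assumed layout: one second-level heading per recommended topic
    for section in "Project overview" "Technology stack" "API specification" \
                   "Data models" "UI specification" "Test requirements"; do
      printf '\n## %s\n\nTODO\n' "$section"
    done
  } > "$dir/BUILD_PLAN.md"
}

# Usage:
#   new_project myapp
```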

### 3. Launch with your project name

```bash
# Launch with the build plan in prompts/myapp/
make launch PROJECT_NAME=myapp

# Or pass the same override to the launch-local target
make launch-local PROJECT_NAME=myapp
```

### What PROJECT_NAME controls

- `prompts/{PROJECT_NAME}/BUILD_PLAN.md` is loaded as the build plan
- `prompts/{PROJECT_NAME}/EXAMPLE_TEST.txt` (optional) is loaded as test guidance
- `prompts/{PROJECT_NAME}/DEBUGGING_GUIDE.md` (optional) is loaded for debugging context
- Shared prompts in `prompts/system_prompt.txt` and `prompts/DEBUGGING_GUIDE.md` are always loaded
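
To see which of these files a given `PROJECT_NAME` resolves to, a minimal sketch follows. `list_prompt_files` is a hypothetical helper, and the order it prints (shared files first) is an assumption, not necessarily the order the agent loads them.

```bash
# Hypothetical helper: list the prompt files present for a project (run from the repo root)
list_prompt_files() {
  local project=${1:-canopy} file
  # BUILD_PLAN.md is the only required project file
  if [ ! -f "prompts/$project/BUILD_PLAN.md" ]; then
    echo "missing required file: prompts/$project/BUILD_PLAN.md" >&2
    return 1
  fi
  # Assumed order: shared prompts, then project-specific files
  for file in prompts/system_prompt.txt prompts/DEBUGGING_GUIDE.md \
              "prompts/$project/BUILD_PLAN.md" \
              "prompts/$project/EXAMPLE_TEST.txt" \
              "prompts/$project/DEBUGGING_GUIDE.md"; do
    if [ -f "$file" ]; then echo "$file"; fi
  done
}

# Usage:
#   list_prompt_files myapp
```

Running it before `make launch` catches a mistyped project name early.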

## Resetting the Agent

To wipe all agent state and start fresh:

```bash
make reset
```

This performs the following:

1. **Deletes the `agent-runtime` branch** (local and remote) — removes all generated code
2. **Closes all open issues** with the `agent-building` label
3. **Clears SSM parameters** — `/claude-code/current-issue`, `/claude-code/session-id`, `/claude-code/infra/deploy-state`
4. **Empties S3 buckets** — screenshots and previews
5. **Invalidates CloudFront caches** — ensures stale content is purged

After a reset, create a new GitHub issue and have an authorized approver add a reaction to trigger a fresh build.
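
A read-only sketch for confirming that steps 1 to 3 took effect before you start a new build. `verify_reset` is a hypothetical helper. It assumes the remote is named `origin` and that clearing an SSM parameter means deleting it.

```bash
# Hypothetical helper: report leftover agent state, return 1 if any is found
verify_reset() {
  local leftover=0 name
  # --exit-code makes ls-remote succeed only when the branch exists (remote assumed: origin)
  if git ls-remote --exit-code --heads origin agent-runtime >/dev/null; then
    echo "leftover branch: agent-runtime"
    leftover=1
  fi
  if [ -n "$(gh issue list --label agent-building --state open --json number --jq '.[].number')" ]; then
    echo "leftover open issues: agent-building"
    leftover=1
  fi
  # Assumption: cleared parameters are deleted, so get-parameter should fail
  for name in /claude-code/current-issue /claude-code/session-id /claude-code/infra/deploy-state; do
    if aws ssm get-parameter --name "$name" >/dev/null 2>&1; then
      echo "leftover parameter: $name"
      leftover=1
    fi
  done
  return "$leftover"
}

# Usage:
#   verify_reset && echo "clean"
```

Expired credentials also make these lookups fail and would look clean, so confirm `aws sts get-caller-identity` and `gh auth status` succeed first.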

## Configuration

Override any variable on the command line:

```bash
make launch PROJECT_NAME=myapp SESSION_DURATION_HOURS=2.0 DEFAULT_MODEL=us.anthropic.claude-opus-4-6-v1
```

Key variables (set in `Makefile`, `Makefile.local`, or the environment):

| Variable | Default | Description |
|----------|---------|-------------|
| `PROJECT_NAME` | `canopy` | Which build plan to use (`prompts/{name}/`) |
| `DEFAULT_MODEL` | `us.anthropic.claude-opus-4-6-v1` | Bedrock model ID |
| `SESSION_DURATION_HOURS` | `7.0` | Max agent session length |
| `PUSH_INTERVAL_SECONDS` | `300` | How often to push commits |
| `SCREENSHOT_INTERVAL_SECONDS` | `300` | How often to capture screenshots |
| `AWS_PROFILE` | `default` | AWS CLI profile |
| `AWS_REGION` | `us-east-1` | AWS region |
| `GITHUB_REPO` | _(set in Makefile.local)_ | Target GitHub repo (owner/repo) |

Run `make show-config` to see all current values.
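
The session length and the two interval settings together give a rough upper bound on how many periodic pushes and screenshots a run produces. A quick sketch of that arithmetic, assuming each timer fires once per interval for the whole session; `intervals_per_session` is a hypothetical helper.

```bash
# Hypothetical helper: whole intervals that fit in a session (hours * 3600 / seconds)
# Assumption: the timer fires once per interval for the full session
intervals_per_session() {
  awk -v hours="$1" -v seconds="$2" 'BEGIN { printf "%d\n", hours * 3600 / seconds }'
}

intervals_per_session 7.0 300   # defaults: prints 84
intervals_per_session 2.0 300   # SESSION_DURATION_HOURS=2.0: prints 24
```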

## Project Structure

```
├── bedrock_entrypoint.py           # Main orchestrator — clones repo, starts agent
├── claude_code.py                  # Agent session manager (Claude SDK wrapper)
├── src/
│   ├── cloudwatch_metrics.py       # Heartbeat and metrics
│   ├── github_integration.py       # GitHub API operations
│   └── git_operations.py           # Git commit/push logic
├── prompts/
│   ├── system_prompt.txt           # Shared system prompt (all projects)
│   ├── DEBUGGING_GUIDE.md          # Shared debugging tips
│   ├── FRONTEND_AESTHETICS_GUIDE.md # UI design guidance
│   └── canopy/                     # Canopy project build plan
│       ├── BUILD_PLAN.md
│       ├── EXAMPLE_TEST.txt
│       ├── DEBUGGING_GUIDE.md
│       └── system_prompt.txt
├── frontend-scaffold-template/     # React + Vite + Tailwind scaffold
├── infrastructure/                 # CDK stack (ECR, S3, CloudFront, IAM)
├── .github/workflows/
│   ├── issue-poller.yml            # Polls for approved issues
│   ├── agent-builder.yml           # Invokes AgentCore
│   └── deploy-preview.yml          # Deploys built app to CloudFront
└── Makefile                        # All management commands
```

## License

Apache 2.0
